---
name: competitive-brief
description: Create a competitive analysis brief for one or more competitors or a feature area. Use when informing product strategy or feature prioritization, building sales battle cards, prepping board or investor materials, or deciding where to differentiate vs. achieve parity.
argument-hint: "<competitor or feature area>"
---

# Competitive Brief

> If you see unfamiliar placeholders or need to check which tools are connected, see [CONNECTORS.md](../../CONNECTORS.md).

Create a competitive analysis brief for one or more competitors or a feature area.

## Usage

```
/competitive-brief $ARGUMENTS
```

## Workflow

### 1. Scope the Analysis

Ask the user:
- **Competitor(s)**: Which competitor(s) should the brief analyze, or which feature area should it compare across competitors?
- **Focus**: Full product comparison, specific feature area, pricing/packaging, go-to-market, or positioning?
- **Context**: What decision will this inform? (product strategy, sales enablement, investor/board materials, feature prioritization)

### 2. Research

**Via web search**:
- Product pages and feature lists
- Pricing pages and packaging
- Recent product launches, blog posts, and changelogs
- Press coverage and analyst reports
- Customer reviews and ratings (G2, Capterra, TrustRadius)
- Job postings (signal of strategic direction)
- Social media and community discussions

If **~~knowledge base** is connected:
- Search for existing competitive analysis documents
- Find win/loss reports or sales battle cards
- Pull prior competitive research

If **~~chat** is connected:
- Search for competitive mentions in sales or product channels
- Find recent deal feedback involving competitors

### 3. Generate the Brief

#### Competitor Overview
For each competitor:
- Company summary: founding, size, funding/revenue if public, target market
- Product positioning: how they describe themselves, who they target
- Recent momentum: launches, funding, partnerships, customer wins

#### Feature Comparison
Compare capabilities across key areas relevant to the analysis. See **Feature Comparison Matrices** below for rating scales and matrix templates.

#### Positioning Analysis
Analyze how each competitor positions itself: target customer, category claim, key differentiator, and value proposition. See **Positioning Analysis Frameworks** below for the positioning statement template and message architecture levels.

#### Strengths and Weaknesses
For each competitor:
- **Strengths**: Where they genuinely excel. What customers praise.
- **Weaknesses**: Where they fall short. What customers complain about.
- Be honest and evidence-based. Do not dismiss competitors or inflate their weaknesses.

#### Opportunities
Based on the analysis:
- What gaps in competitor offerings could we exploit?
- What are customers asking for that no one provides well?
- Where are competitors making bets we disagree with?
- What market shifts could favor our approach?

#### Threats
- Where are competitors investing heavily?
- What competitive moves could disrupt our position?
- Where are we most vulnerable?
- What would a "nightmare scenario" competitive move look like?

#### Strategic Implications
Tie the analysis back to product strategy:
- What should we build, accelerate, or deprioritize based on this analysis?
- Where should we differentiate vs. achieve parity?
- How should we adjust positioning or messaging?
- What should we monitor going forward?

### 4. Follow Up

After generating the brief:
- Ask if the user wants to dive deeper on any section
- Offer to create a one-page summary for executives
- Offer to create sales battle cards for competitive deals
- Offer to draft a "how to win against [competitor]" guide
- Offer to set up a monitoring plan for competitive moves

## Competitive Landscape Mapping

### Identifying the Competitive Set
Define competitors at multiple levels:

**Direct competitors**: Products that solve the same problem for the same users in the same way.
- These are the products your customers actively evaluate against you
- They appear in your deals, in customer comparisons, and in review site matchups

**Indirect competitors**: Products that solve the same problem but differently.
- Different approach to the same user need (e.g., spreadsheets vs a dedicated project management tool)
- Include "non-consumption": sometimes the real alternative is that the buyer does nothing or keeps a manual process

**Adjacent competitors**: Products that do not compete today but could.
- Companies with similar technology, customer base, or distribution that could expand into your space
- Larger platforms that could add your functionality as a feature
- Startups attacking a niche that could grow into your core market

**Substitute solutions**: Entirely different ways users solve the underlying need.
- Hiring a person instead of buying software
- Using a general-purpose tool (Excel, email) instead of a specialized one
- Outsourcing the process entirely
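
The four levels above can be applied as an ordered set of yes/no questions. This is a minimal sketch, assuming you answer those questions yourself for each candidate. The `Candidate` fields, the `classify` helper, and the check order are hypothetical, and the line between indirect and substitute remains a judgment call (a spreadsheet could be either).

```python
from dataclasses import dataclass


@dataclass
class Candidate:
    # Hypothetical fields: each is an analyst's yes/no judgment.
    name: str
    same_problem: bool = False
    same_users: bool = False
    same_approach: bool = False
    entirely_different: bool = False  # e.g., hiring or outsourcing instead of buying
    could_enter: bool = False  # has the technology, customers, or distribution to expand


def classify(candidate: Candidate) -> str:
    """Return the competitive level for one candidate (assumed check order)."""
    if candidate.same_problem and candidate.entirely_different:
        return "substitute"
    if candidate.same_problem and candidate.same_users and candidate.same_approach:
        return "direct"
    if candidate.same_problem:
        return "indirect"
    if candidate.could_enter:
        return "adjacent"
    return "out of scope"


# Illustrative candidates, not real companies.
rival = Candidate("Competitor A", same_problem=True, same_users=True, same_approach=True)
platform = Candidate("Large platform", could_enter=True)
print(classify(rival))     # direct
print(classify(platform))  # adjacent
```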

### Landscape Map
Position competitors on meaningful dimensions:

**Common axes**:
- Breadth vs depth (suite vs point solution)
- SMB vs enterprise (market segment focus)
- Self-serve vs sales-led (go-to-market approach)
- Simple vs powerful (product complexity)
- Horizontal vs vertical (general purpose vs industry-specific)

Choose axes that reveal strategic positioning differences relevant to your market. The right axes make competitive dynamics visible.
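
One way to test a pair of axes is to place each product in a quadrant and see which quadrants are crowded or empty. This sketch assumes a hypothetical 0-10 score per axis with a midpoint of 5. The `quadrants` helper and all scores are illustrative.

```python
from itertools import product

X_LABELS = ("SMB", "enterprise")        # low end, high end of the x axis
Y_LABELS = ("self-serve", "sales-led")  # low end, high end of the y axis
MIDPOINT = 5  # assumption: scores run from 0 to 10


def quadrants(positions: dict[str, tuple[int, int]]) -> dict[tuple[str, str], list[str]]:
    """Group products by quadrant, keeping empty quadrants visible."""
    grid = {quadrant: [] for quadrant in product(X_LABELS, Y_LABELS)}
    for name, (x, y) in positions.items():
        key = (X_LABELS[int(x >= MIDPOINT)], Y_LABELS[int(y >= MIDPOINT)])
        grid[key].append(name)
    return grid


# Illustrative scores, not real data.
grid = quadrants({"Our Product": (3, 2), "Competitor A": (8, 9), "Competitor B": (7, 6)})
empty = [quadrant for quadrant, names in grid.items() if not names]
print(empty)  # [('SMB', 'sales-led'), ('enterprise', 'self-serve')]
```

If every product lands in one quadrant, the axes are probably not revealing much. An empty quadrant may be an opening, or it may be empty because buyers do not want that combination.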

### Monitoring the Landscape
Track competitive movements over time:
- Product launches and feature releases (changelogs, blog posts, press releases)
- Pricing and packaging changes
- Funding rounds and acquisitions
- Key hires and job postings (signal strategic direction)
- Customer wins and losses (especially your wins/losses)
- Analyst and review coverage
- Partnership announcements
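
Tracking movement is easier if each review records the same facts and you compare them against the previous review. A minimal sketch, assuming each snapshot is a flat dictionary; the `diff_snapshots` helper, field names, and values are hypothetical.

```python
def diff_snapshots(old: dict, new: dict) -> dict:
    """Return {field: (old value, new value)} for every field that changed."""
    changes = {}
    # Union of keys catches added and removed fields; a missing side shows as None.
    for field in sorted(old.keys() | new.keys()):
        if old.get(field) != new.get(field):
            changes[field] = (old.get(field), new.get(field))
    return changes


# Illustrative snapshots of one competitor, not real data.
previous = {"pricing_model": "per-seat", "free_tier": True}
current = {"pricing_model": "usage-based", "free_tier": True, "partner": "Partner X"}
changes = diff_snapshots(previous, current)
print(changes)
# {'partner': (None, 'Partner X'), 'pricing_model': ('per-seat', 'usage-based')}
```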

## Feature Comparison Matrices

### Building a Feature Comparison
1. **Define capability areas**: Group features into functional categories that matter to buyers (not your internal architecture). Use the categories buyers use when evaluating.
2. **List specific capabilities**: Under each area, list the specific features or capabilities to compare.
3. **Rate each competitor**: Use a consistent rating scale.

### Rating Scale Options

**Simple (recommended for most cases)**:
- Strong: Market-leading capability. Deep functionality, well-executed.
- Adequate: Functional capability. Gets the job done but not differentiated.
- Weak: Exists but limited. Significant gaps or poor execution.
- Absent: Does not have this capability.

**Detailed (for deep-dive comparisons)**:
- 5: Best-in-class. Defines the standard others aspire to.
- 4: Strong. Fully-featured and well-executed.
- 3: Adequate. Meets basic needs without differentiation.
- 2: Limited. Exists but with significant gaps.
- 1: Minimal. Barely functional or in early beta.
- 0: Absent. Not available.
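
A deep-dive rated on the detailed scale can be collapsed to the simple scale for a summary. The mapping in this sketch is an assumption based on the wording of the two scales (4-5 as Strong, 1-2 as Weak), and `to_simple` is a hypothetical helper.

```python
# Assumed mapping from the detailed scale to the simple scale.
DETAILED_TO_SIMPLE = {
    5: "Strong",
    4: "Strong",
    3: "Adequate",
    2: "Weak",
    1: "Weak",
    0: "Absent",
}


def to_simple(score: int) -> str:
    """Collapse a 0-5 rating to its simple-scale label."""
    if score not in DETAILED_TO_SIMPLE:
        raise ValueError(f"rating must be an integer from 0 to 5, got {score!r}")
    return DETAILED_TO_SIMPLE[score]


print([to_simple(score) for score in (5, 3, 1, 0)])
# ['Strong', 'Adequate', 'Weak', 'Absent']
```

The conversion only works in one direction: a simple "Strong" does not tell you whether the detailed rating was 4 or 5.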

### Comparison Matrix Template
```
| Capability Area | Our Product | Competitor A | Competitor B |
|-----------------|-------------|--------------|--------------|
| [Area 1]        |             |              |              |
|   [Feature 1]   | Strong      | Adequate     | Absent       |
|   [Feature 2]   | Adequate    | Strong       | Weak         |
| [Area 2]        |             |              |              |
|   [Feature 3]   | Strong      | Strong       | Adequate     |
```
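
For larger comparisons, generating the table from structured ratings keeps the scale consistent and catches missing cells. A minimal sketch, assuming the simple scale and a nested area-to-feature dictionary; `render_matrix` is a hypothetical helper and does not pad columns.

```python
SCALE = {"Strong", "Adequate", "Weak", "Absent"}


def render_matrix(products: list[str], areas: dict[str, dict[str, list[str]]]) -> str:
    """Build a Markdown matrix with one header row per capability area."""
    lines = [
        "| Capability Area | " + " | ".join(products) + " |",
        "|" + "---|" * (len(products) + 1),
    ]
    for area, features in areas.items():
        lines.append(f"| {area} |" + " |" * len(products))  # area row has empty cells
        for feature, ratings in features.items():
            # Require exactly one valid rating per product.
            if len(ratings) != len(products) or not set(ratings) <= SCALE:
                raise ValueError(f"invalid ratings for {feature}: {ratings}")
            lines.append(f"|   {feature} | " + " | ".join(ratings) + " |")
    return "\n".join(lines)


# Placeholder ratings taken from the template.
table = render_matrix(
    ["Our Product", "Competitor A", "Competitor B"],
    {"[Area 1]": {"[Feature 1]": ["Strong", "Adequate", "Absent"]}},
)
print(table)
```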

### Tips for Feature Comparison
- Rate based on real product experience, customer feedback, and reviews, not just marketing claims
- Features exist on a spectrum. "Has feature X" is less useful than "How well does it do X?"
- Weight the comparison by what matters to your target customers, not by total feature count
- Update regularly, because feature comparisons go stale quickly
- Be honest about where competitors are ahead. A comparison that always shows you winning is not credible.
- Include the "why it matters" for each capability area. Not all features matter equally to buyers.
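
Weighting by buyer priority can be sketched as a weighted average. The point values (0-3), the weights, and the `weighted_score` helper are assumptions; the ratings reuse the placeholder values from the matrix template.

```python
POINTS = {"Strong": 3, "Adequate": 2, "Weak": 1, "Absent": 0}  # assumed point values


def weighted_score(ratings: dict[str, str], weights: dict[str, int]) -> float:
    """Average the rating points, weighted by how much buyers care about each feature."""
    total = sum(POINTS[ratings[feature]] * weight for feature, weight in weights.items())
    return total / sum(weights.values())


ours = {"Feature 1": "Strong", "Feature 2": "Adequate", "Feature 3": "Strong"}
rival = {"Feature 1": "Adequate", "Feature 2": "Strong", "Feature 3": "Strong"}

# Hypothetical weights: buyers care three times as much about Feature 2.
buyer_weights = {"Feature 1": 1, "Feature 2": 3, "Feature 3": 1}
print(weighted_score(ours, buyer_weights))   # 2.4
print(weighted_score(rival, buyer_weights))  # 2.8
```

With equal weights the two products tie; the buyer weights put the competitor ahead. Show the weights alongside any score, since they drive the result.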

## Positioning Analysis Frameworks

### Positioning Statement Analysis
For each competitor, extract their positioning:

**Template**: For [target customer] who [need/problem], [Product] is a [category] that [key benefit]. Unlike [competitor/alternative], [Product] [key differentiator].

**Sources for positioning**:
- Homepage headline and subheadline
- Product description on app stores or review sites
- Sales pitch decks (sometimes leaked or shared by prospects)
- Analyst briefing materials
- Earnings call language (for public companies)
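
Filling the template field by field shows which parts of a competitor's positioning the sources do not cover. In this sketch, the field names, the `positioning` helper, and the sample competitor are hypothetical.

```python
TEMPLATE = (
    "For {customer} who {need}, {product} is a {category} that {benefit}. "
    "Unlike {alternative}, {product} {differentiator}."
)
# Hypothetical field names for the template's bracketed slots.
FIELDS = ("customer", "need", "product", "category", "benefit", "alternative", "differentiator")


def positioning(**parts: str) -> str:
    """Fill the template, marking missing fields instead of guessing them."""
    filled = {field: parts.get(field) or f"[{field}: not found]" for field in FIELDS}
    return TEMPLATE.format(**filled)


# Illustrative competitor; the differentiator is deliberately left out.
statement = positioning(
    customer="small sales teams",
    need="track deals by hand",
    product="Competitor A",
    category="CRM",
    benefit="automates follow-ups",
    alternative="spreadsheets",
)
print(statement)
```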

### Message Architecture Analysis
How does each competitor communicate value?

- **Level 1 (Category)**: What category do they claim? (CRM, project management, collaboration platform)
- **Level 2 (Differentiator)**: What makes them different within that category? (AI-powered, all-in-one, developer-first)
- **Level 3 (Value Proposition)**: What outcome do they promise? (Close deals faster, ship products faster, never miss a deadline)
- **Level 4 (Proof Points)**: What evidence do they provide? (Customer logos, metrics, awards, case studies)

### Positioning Gaps and Opportunities
Look for:
- **Unclaimed positions**: Value propositions that matter to buyers but that no competitor owns
- **Crowded positions**: Claims every competitor makes that have lost meaning
- **Emerging positions**: New value propositions driven by market changes (AI, remote work, compliance)
- **Vulnerable positions**: Claims competitors make that they cannot fully deliver on
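
Three of these position types reduce to set comparisons once claims are normalized to shared labels. A minimal sketch, assuming at least one competitor and a "delivered" set built from reviews or hands-on testing; `positioning_gaps` and the sample claims are hypothetical. Emerging positions are left out because they depend on market judgment rather than current claims.

```python
def positioning_gaps(
    buyer_needs: set[str],
    claimed: dict[str, set[str]],
    delivered: dict[str, set[str]],
) -> dict[str, set]:
    """Find unclaimed, crowded, and vulnerable positions (assumes claimed is non-empty)."""
    return {
        # Buyers care, but no competitor claims it.
        "unclaimed": buyer_needs - set().union(*claimed.values()),
        # Every competitor claims it.
        "crowded": set.intersection(*claimed.values()),
        # Claimed by a competitor without evidence of delivery.
        "vulnerable": {
            (name, claim)
            for name, claims in claimed.items()
            for claim in claims - delivered.get(name, set())
        },
    }


# Illustrative claims, not real data.
gaps = positioning_gaps(
    buyer_needs={"fast setup", "audit trail", "all-in-one"},
    claimed={"A": {"all-in-one", "AI-powered"}, "B": {"all-in-one", "fast setup"}},
    delivered={"A": {"all-in-one"}, "B": {"all-in-one", "fast setup"}},
)
print(gaps["unclaimed"])   # {'audit trail'}
print(gaps["crowded"])     # {'all-in-one'}
print(gaps["vulnerable"])  # {('A', 'AI-powered')}
```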

## Win/Loss Analysis Methodology

### Conducting Win/Loss Analysis
Win/loss analysis reveals why you actually win and lose deals. Because it reflects real buying decisions, it is the most actionable competitive intelligence.

**Data sources**:
- CRM notes from the sales team (available immediately, but biased)
- Customer interviews shortly after the decision (most valuable, least biased)
- Churned customer surveys or exit interviews
- Prospect surveys (for lost deals)

### Win/Loss Interview Questions
For wins:
- What problem were you trying to solve?
- What alternatives did you evaluate? (Reveals competitive set)
- Why did you choose us over alternatives?
- What almost made you choose someone else?
- What would we need to lose for you to reconsider?

For losses:
- What problem were you trying to solve?
- What did you end up choosing? Why?
- Where did our product fall short?
- What could we have done differently?
- Would you reconsider us in the future? Under what conditions?

### Analyzing Win/Loss Data
- Track win/loss reasons over time. Are patterns changing?
- Segment by deal type: enterprise vs SMB, new vs expansion, industry vertical
- Identify the top 3-5 reasons for wins and losses
- Distinguish between product reasons (features, quality) and non-product reasons (pricing, brand, relationship, timing)
- Calculate win rates by competitor: of the closed deals involving each competitor, what percentage did you win?
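
The win-rate and segmentation steps can be sketched as follows, assuming deals are exported with an outcome, a segment, and a list of competitors. The field names, the `win_rates` helper, and the sample deals are hypothetical. Open deals are excluded, and a deal with several competitors counts once for each.

```python
from collections import defaultdict
from typing import Optional


def win_rates(deals: list[dict], segment: Optional[str] = None) -> dict[str, tuple[float, int]]:
    """Return {competitor: (win rate, closed deal count)}, optionally for one segment."""
    wins = defaultdict(int)
    closed = defaultdict(int)
    for deal in deals:
        if deal["outcome"] not in ("won", "lost"):
            continue  # skip deals that have not closed
        if segment is not None and deal["segment"] != segment:
            continue
        for competitor in deal["competitors"]:
            closed[competitor] += 1
            if deal["outcome"] == "won":
                wins[competitor] += 1
    return {name: (wins[name] / count, count) for name, count in closed.items()}


# Illustrative deals with hypothetical field names, not real data.
deals = [
    {"outcome": "won", "segment": "SMB", "competitors": ["A"]},
    {"outcome": "lost", "segment": "enterprise", "competitors": ["A", "B"]},
    {"outcome": "won", "segment": "enterprise", "competitors": ["B"]},
    {"outcome": "open", "segment": "SMB", "competitors": ["A"]},
]
print(win_rates(deals))                # {'A': (0.5, 2), 'B': (0.5, 2)}
print(win_rates(deals, "enterprise"))  # {'A': (0.0, 1), 'B': (0.5, 2)}
```

Report the deal count next to each rate, since a percentage based on a handful of deals can swing widely.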

### Common Win/Loss Patterns
- **Feature gap**: Competitor has a specific capability you lack, and the buyer treats it as a dealbreaker
- **Integration advantage**: Competitor integrates with tools the buyer already uses
- **Pricing structure**: The competitor is not always cheaper; sometimes a different pricing model (per-seat vs usage-based) fits the buyer better
- **Incumbent advantage**: Buyer sticks with what they have because switching cost is too high
- **Sales execution**: Better demo, faster response, more relevant case studies
- **Brand/trust**: Buyer chooses the safer or better-known option
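
Tagging each lost deal with one of these patterns makes it easy to rank reasons and separate product from non-product causes. This sketch assumes one primary tag per deal and treats feature gaps and integrations as the product reasons; `summarize_losses` and the sample tags are hypothetical.

```python
from collections import Counter

# Assumption: only these two patterns count as product reasons.
PRODUCT_REASONS = {"feature gap", "integration advantage"}


def summarize_losses(reasons: list[str], top_n: int = 3) -> tuple[list[tuple[str, int]], float]:
    """Return the most common reasons and the share that are product-related."""
    counts = Counter(reasons)
    product_losses = sum(n for reason, n in counts.items() if reason in PRODUCT_REASONS)
    share = product_losses / len(reasons) if reasons else 0.0
    return counts.most_common(top_n), share


# Illustrative tags, not real data.
top, product_share = summarize_losses([
    "feature gap", "pricing structure", "feature gap",
    "incumbent advantage", "feature gap", "pricing structure",
])
print(top)  # [('feature gap', 3), ('pricing structure', 2), ('incumbent advantage', 1)]
print(product_share)  # 0.5
```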

## Market Trend Identification

### Sources for Trend Identification
- **Industry analyst reports**: Gartner, Forrester, IDC for market sizing and trends
- **Venture capital**: What are VCs funding? Investment themes signal where investors see opportunity.
- **Conference themes**: What are industry events focusing on? What topics draw the biggest audiences?
- **Technology shifts**: New platforms, APIs, or capabilities that enable new product categories
- **Regulatory changes**: New regulations that create requirements or opportunities
- **Customer behavior changes**: How are user expectations evolving? (e.g., mobile-first, AI-assisted, privacy-conscious)
- **Talent movement**: Where are top people going? What skills are in demand?

### Trend Analysis Framework
For each trend identified:

1. **What is changing?** Describe the trend clearly and specifically.
2. **Why now?** What is driving this change? (Technology, regulation, behavior, economics)
3. **Who is affected?** Which customer segments or market categories?
4. **What is the timeline?** Is this happening now, in 1-2 years, or in 3-5 years?
5. **What is the implication for us?** How should this influence our product strategy?
6. **What are competitors doing?** How are they responding to this trend?

### Separating Signal from Noise
- **Signals**: Trends backed by behavioral data, growing investment, regulatory action, or customer demand
- **Noise**: Trends backed only by media hype, conference buzz, or competitor announcements without customer traction
- Test trends against your own customer data: are YOUR customers asking for this or experiencing this change?
- Be wary of "trend of the year" hype cycles. Many trends that dominate industry conversation do not materially affect your customers for years.
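
These tests can be sketched as a two-step filter: check the type of evidence, then check your own customer data. The evidence labels mirror the list above; the `assess_trend` helper, the one-item threshold, and the third "unconfirmed" outcome are assumptions.

```python
SIGNAL_EVIDENCE = {
    "behavioral data",
    "growing investment",
    "regulatory action",
    "customer demand",
}


def assess_trend(evidence: set[str], seen_in_our_customers: bool) -> str:
    """Label a trend from its evidence types (assumed threshold: one signal type)."""
    if not evidence & SIGNAL_EVIDENCE:
        return "noise"  # only hype, buzz, or announcements
    return "signal" if seen_in_our_customers else "unconfirmed signal"


print(assess_trend({"media hype", "conference buzz"}, False))     # noise
print(assess_trend({"growing investment", "media hype"}, False))  # unconfirmed signal
print(assess_trend({"regulatory action"}, True))                  # signal
```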

### Strategic Response Options
For each significant trend, choose one response:
- **Lead**: Invest early and try to define the category or approach. High risk, high reward.
- **Fast follow**: Wait for early signals of customer demand, then move quickly. Lower risk but harder to differentiate.
- **Monitor**: Track the trend but do not invest yet. Set triggers for when to act.
- **Ignore**: Explicitly decide this trend is not relevant to your strategy. Document why.

The right response depends on your competitive position, your customer base, your resources, and how fast the trend is moving.
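
One possible way to combine those factors is a short decision rule that produces a starting recommendation to debate. The rule order, the yes/no inputs, and the `suggest_response` helper are all assumptions, not a fixed method.

```python
def suggest_response(
    relevant: bool,         # does the trend matter to our strategy?
    has_resources: bool,    # can we fund a response now?
    well_positioned: bool,  # competitive position
    fast_moving: bool,      # speed of the trend
    customer_demand: bool,  # early demand in our customer base
) -> str:
    """Map yes/no judgments to a response option (hypothetical rule order)."""
    if not relevant:
        return "Ignore"
    if not has_resources:
        return "Monitor"
    if well_positioned and fast_moving:
        return "Lead"
    return "Fast follow" if customer_demand else "Monitor"


choice = suggest_response(
    relevant=True,
    has_resources=True,
    well_positioned=False,
    fast_moving=True,
    customer_demand=True,
)
print(choice)  # Fast follow
```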

## Output Format

Use tables for feature comparisons and clear headers for each section. Keep the strategic implications section concise and actionable, since it delivers the most value to the reader.

## Tips

- Be honest about competitor strengths. Dismissing competitors makes the analysis useless.
- Focus on what matters to customers, not what matters to product teams. Customers do not care about architectural elegance.
- Pricing is hard to compare fairly. Note the caveats (different packaging, usage-based vs seat-based, enterprise custom pricing).
- Job postings are underrated competitive intelligence. A competitor hiring ML engineers is likely investing in ML-driven capabilities.
- Customer reviews are gold. They reveal what real users love and hate, unfiltered by marketing.
- The most valuable part of competitive analysis is the "so what": the strategic implications. Do not skip it.
- Competitive analysis has a shelf life. Note the date and flag areas that change quickly.
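
The shelf-life tip can be made concrete by recording when each section was last checked. In this sketch, the section names, day limits, dates, and `stale_sections` helper are assumptions to adjust for your market.

```python
from datetime import date

# Assumed review intervals in days; tune them to how fast your market moves.
SHELF_LIFE_DAYS = {"pricing": 90, "features": 90, "positioning": 180}


def stale_sections(last_checked: dict[str, date], today: date) -> list[str]:
    """List sections whose last check is older than their shelf life."""
    return sorted(
        section
        for section, checked in last_checked.items()
        if (today - checked).days > SHELF_LIFE_DAYS[section]
    )


# Illustrative dates.
checked = {
    "pricing": date(2024, 1, 15),
    "features": date(2024, 4, 1),
    "positioning": date(2024, 1, 15),
}
print(stale_sections(checked, today=date(2024, 5, 1)))  # ['pricing']
```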
