---
name: metrics-review
description: Review and analyze product metrics with trend analysis and actionable insights. Use when running a weekly, monthly, or quarterly metrics review, investigating a sudden spike or drop, comparing performance against targets, or turning raw numbers into a scorecard with recommended actions.
argument-hint: "<time period or metric focus>"
---

# Metrics Review

> If you see unfamiliar placeholders or need to check which tools are connected, see [CONNECTORS.md](../../CONNECTORS.md).

Review and analyze product metrics, identify trends, and surface actionable insights.

## Usage

```
/metrics-review $ARGUMENTS
```

## Workflow

### 1. Gather Metrics Data

If **~~product analytics** is connected:
- Pull key product metrics for the relevant time period
- Get comparison data (previous period, same period last year, targets)
- Pull segment breakdowns if available

If no analytics tool is connected, ask the user to provide:
- The metrics and their values (paste a table, screenshot, or describe)
- Comparison data (previous period, targets)
- Any context on recent changes (launches, incidents, seasonality)

Ask the user:
- Which time period should the review cover? (last week, last month, last quarter)
- Which metrics should it focus on, or should it cover the full product metrics suite?
- Are there specific targets or goals to compare against?
- Are there known events that might explain changes (launches, outages, marketing campaigns, seasonality)?

### 2. Organize the Metrics

Structure the review using a metrics hierarchy: the North Star metric at the top, L1 health indicators (acquisition, activation, engagement, retention, monetization, satisfaction) beneath it, and L2 diagnostic metrics for drill-down. See **Product Metrics Hierarchy** below for full definitions.

If the user has not defined their metrics hierarchy, help them identify their North Star and key L1 metrics before proceeding.

### 3. Analyze Trends

For each key metric:
- **Current value**: What is the metric today?
- **Trend**: Up, down, or flat compared to previous period? Over what timeframe?
- **vs Target**: How does it compare to the goal or target?
- **Rate of change**: Is the trend accelerating or decelerating?
- **Anomalies**: Any sudden changes, spikes, or drops?
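
The first four checks can be sketched as a small function. This is a minimal sketch, assuming a series of nonzero values ordered oldest to newest. The function name, the 1% "flat" band, and the sample numbers are hypothetical, and anomaly detection is left out.

```python
FLAT_BAND = 0.01  # assumption: moves under 1% count as flat


def summarize_trend(values: list[float], target: float) -> dict:
    """Hypothetical helper: summarize the last three periods of a metric."""
    if len(values) < 3:
        raise ValueError("need at least three periods to judge rate of change")
    before, previous, current = values[-3:]
    change = (current - previous) / previous
    prior_change = (previous - before) / before

    if abs(change) < FLAT_BAND:
        trend = "flat"
    else:
        trend = "up" if change > 0 else "down"

    # Compare this period's change with the one before it.
    if change * prior_change < 0:
        pace = "reversing"
    elif abs(change) > abs(prior_change):
        pace = "accelerating"
    elif abs(change) < abs(prior_change):
        pace = "decelerating"
    else:
        pace = "steady"

    return {
        "current": current,
        "trend": trend,
        "change": change,
        "vs_target": (current - target) / target,
        "pace": pace,
    }


# Illustrative data: +10% followed by +20%, against a target of 120.
print(summarize_trend([100, 110, 132], target=120))
# {'current': 132, 'trend': 'up', 'change': 0.2, 'vs_target': 0.1, 'pace': 'accelerating'}
```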

Identify correlations:
- Do changes in one metric correlate with changes in another?
- Are there leading indicators that predict lagging metric changes?
- Do segment breakdowns reveal that an aggregate trend is driven by a specific cohort?
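
One way to screen for a leading indicator is a lagged Pearson correlation: shift one series by a few periods and see which lag lines up best. This sketch assumes two equal-length, non-constant series of period-over-period changes; the function names and data are hypothetical.

```python
from math import sqrt


def pearson(xs: list[float], ys: list[float]) -> float:
    """Pearson correlation of two equal-length, non-constant series."""
    mean_x, mean_y = sum(xs) / len(xs), sum(ys) / len(ys)
    covariance = sum((x - mean_x) * (y - mean_y) for x, y in zip(xs, ys))
    spread = sqrt(
        sum((x - mean_x) ** 2 for x in xs) * sum((y - mean_y) ** 2 for y in ys)
    )
    return covariance / spread


def lagged_correlations(
    leading: list[float], lagging: list[float], max_lag: int
) -> dict[int, float]:
    """Hypothetical helper: correlate leading[t] with lagging[t + lag]."""
    n = len(leading)
    return {
        lag: pearson(leading[: n - lag], lagging[lag:]) for lag in range(max_lag + 1)
    }


# Illustrative weekly changes: retention repeats activation two weeks later.
activation_changes = [1, -2, 3, 0, -1, 2, -3, 1]
retention_changes = [0, 0, 1, -2, 3, 0, -1, 2]

by_lag = lagged_correlations(activation_changes, retention_changes, max_lag=3)
print(max(by_lag, key=by_lag.get))  # 2
```

Correlating changes rather than raw levels matters: two metrics that both trend upward will correlate even when they are unrelated. Treat a strong lag as a hypothesis to investigate, not as proof of causation.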

### 4. Generate the Review

#### Summary
2-3 sentences: overall product health, most notable changes, key callout.

#### Metric Scorecard
Table format for quick scanning:

| Metric | Current | Previous | Change | Target | Status |
|--------|---------|----------|--------|--------|--------|
| [Metric] | [Value] | [Value] | [+/- %] | [Target] | [On track / At risk / Miss] |
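
A fixed rule keeps the Status column consistent from one review to the next. This is a minimal sketch of filling in a row, assuming positive targets and that "At risk" means within 10% of target. The cutoff, function names, and sample values are hypothetical.

```python
AT_RISK_BAND = 0.10  # assumption: within 10% of target counts as "At risk"


def status(current: float, target: float, higher_is_better: bool = True) -> str:
    """Hypothetical rule mapping the gap to target onto a status label."""
    gap = (current - target) / target
    if not higher_is_better:
        gap = -gap  # for metrics like churn, being above target is bad
    if gap >= 0:
        return "On track"
    return "At risk" if gap >= -AT_RISK_BAND else "Miss"


def scorecard_row(
    name: str,
    current: float,
    previous: float,
    target: float,
    higher_is_better: bool = True,
) -> str:
    """Format one Markdown table row in the scorecard's column order."""
    change = (current - previous) / previous
    label = status(current, target, higher_is_better)
    return f"| {name} | {current} | {previous} | {change:+.1%} | {target} | {label} |"


print(scorecard_row("WAU", 5200, 5000, 5500))
# | WAU | 5200 | 5000 | +4.0% | 5500 | At risk |
print(scorecard_row("Monthly churn (%)", 3.0, 2.5, 2.5, higher_is_better=False))
# | Monthly churn (%) | 3.0 | 2.5 | +20.0% | 2.5 | Miss |
```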

#### Trend Analysis
For each metric worth discussing:
- What happened and how significant the change is
- Why it likely happened (attribution based on known events, correlated metrics, segment analysis)
- Whether this is a one-time event or a sustained trend

#### Bright Spots
What is going well:
- Metrics beating targets
- Positive trends to sustain
- Segments or features showing strong performance

#### Areas of Concern
What needs attention:
- Metrics missing targets or trending negatively
- Early warning signals before they become problems
- Metrics where we lack visibility or understanding

#### Recommended Actions
Specific next steps based on the analysis:
- Investigations to run (dig deeper into a concerning trend)
- Experiments to launch (test hypotheses about what could improve a metric)
- Investments to make (double down on what is working)
- Alerts to set (monitor a metric more closely)

#### Context and Caveats
- Known data quality issues
- Events that affect comparability (outages, holidays, launches)
- Metrics we should be tracking but are not yet

### 5. Follow Up

After generating the review:
- Ask if any metric needs deeper investigation
- Offer to create a dashboard spec for ongoing monitoring
- Offer to draft experiment proposals for areas of concern
- Offer to set up a metrics review template for recurring use

## Product Metrics Hierarchy

### North Star Metric
The single metric that best captures the core value your product delivers to users. It should be:

- **Value-aligned**: Moves when users get more value from the product
- **Leading**: Predicts long-term business success (revenue, retention)
- **Actionable**: The product team can influence it through their work
- **Understandable**: Everyone in the company can understand what it means and why it matters

**Examples by product type**:
- Collaboration tool: Weekly active teams with 3+ members contributing
- Marketplace: Weekly transactions completed
- SaaS platform: Weekly active users completing core workflow
- Content platform: Weekly engaged reading/viewing time
- Developer tool: Weekly deployments using the tool

### L1 Metrics (Health Indicators)
The 5-7 metrics that together give a complete picture of product health. Choose them from the candidates below, which map to the key stages of the user lifecycle:

**Acquisition**: Are new users finding the product?
- New signups or trial starts (volume and trend)
- Signup conversion rate (visitors to signups)
- Channel mix (where new users come from)
- Cost per acquisition (for paid channels)

**Activation**: Are new users reaching the value moment?
- Activation rate: % of new users who complete the key action that predicts retention
- Time to activate: how long from signup to activation
- Setup completion rate: % who complete onboarding steps
- First value moment: when users first experience the core product value

**Engagement**: Are active users getting value?
- DAU / WAU / MAU: active users at different timeframes
- DAU/MAU ratio (stickiness): the share of monthly active users who are active on an average day
- Core action frequency: how often users do the thing that matters most
- Session depth: how much users do per session
- Feature adoption: % of users using key features

**Retention**: Are users coming back?
- D1, D7, D30 retention: % of new users who return 1, 7, or 30 days after signup
- Cohort retention curves: how retention evolves for each signup cohort
- Churn rate: % of users or revenue lost per period
- Resurrection rate: % of churned users who come back

**Monetization**: Is value translating to revenue?
- Conversion rate: free to paid (for freemium)
- MRR / ARR: monthly or annual recurring revenue
- ARPU / ARPA: average revenue per user or account
- Expansion revenue: revenue growth from existing customers
- Net revenue retention: % of recurring revenue retained from existing customers, including expansion, contraction, and churn
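
Net revenue retention is easy to overstate by including new customers. This minimal sketch assumes per-account MRR snapshots at the start and end of the period; the function name, account names, and amounts are hypothetical.

```python
def net_revenue_retention(
    start_mrr: dict[str, float], end_mrr: dict[str, float]
) -> float:
    """Hypothetical helper: end MRR of the starting accounts over their start MRR."""
    # Accounts missing from end_mrr churned and count as 0.
    # Accounts that appear only in end_mrr are new and are ignored.
    retained = sum(end_mrr.get(account, 0) for account in start_mrr)
    return retained / sum(start_mrr.values())


start = {"a": 500, "b": 300, "c": 200}
end = {"a": 800, "b": 250, "d": 400}  # a expanded, b contracted, c churned, d is new

print(f"{net_revenue_retention(start, end):.0%}")  # 105%
```

A value above 100% means expansion outweighed contraction and churn among existing customers.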

**Satisfaction**: How do users feel about the product?
- NPS: Net Promoter Score
- CSAT: Customer Satisfaction Score
- Support ticket volume and resolution time
- App store ratings and review sentiment
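
NPS is not an average of survey scores: it is the percentage of promoters (9-10) minus the percentage of detractors (0-6), so it ranges from -100 to +100. A minimal sketch, assuming raw 0-10 responses; the function name and responses are hypothetical.

```python
def nps(scores: list[int]) -> float:
    """Hypothetical helper: Net Promoter Score from 0-10 responses."""
    promoters = sum(score >= 9 for score in scores)
    detractors = sum(score <= 6 for score in scores)
    # Passives (7-8) count only in the denominator.
    return 100 * (promoters - detractors) / len(scores)


responses = [10, 9, 9, 8, 7, 6, 3, 10, 8, 9]  # 5 promoters, 3 passives, 2 detractors
print(nps(responses))  # 30.0
```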

### L2 Metrics (Diagnostic)
Detailed metrics used to investigate changes in L1 metrics:

- Funnel conversion at each step
- Feature-level usage and adoption
- Segment-specific breakdowns (by plan, company size, geography, user role)
- Performance metrics (page load time, error rate, API latency)
- Content-specific engagement (which features, pages, or content types drive engagement)
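
A segment breakdown is most useful when it shows how much each segment contributed to the overall change. This sketch assumes an additive metric (a count or revenue) where each user belongs to exactly one segment; the function name, plans, and numbers are hypothetical.

```python
def segment_contributions(
    previous: dict[str, float], current: dict[str, float]
) -> list[tuple[str, float]]:
    """Hypothetical helper: each segment's change as a share of the prior total."""
    prior_total = sum(previous.values())
    segments = previous.keys() | current.keys()  # include new and vanished segments
    contributions = {
        segment: (current.get(segment, 0) - previous.get(segment, 0)) / prior_total
        for segment in segments
    }
    # Largest absolute mover first.
    return sorted(contributions.items(), key=lambda item: abs(item[1]), reverse=True)


last_month = {"free": 6000, "pro": 3000, "enterprise": 1000}
this_month = {"free": 5400, "pro": 3500, "enterprise": 1100}  # total is still 10,000

for segment, contribution in segment_contributions(last_month, this_month):
    print(f"{segment}: {contribution:+.1%}")
# free: -6.0%
# pro: +5.0%
# enterprise: +1.0%
```

The contributions sum to the overall percent change. Ratio metrics such as conversion rate do not decompose this way, because a shift in segment mix can move the aggregate even when every segment's rate is unchanged.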

## Common Product Metrics

### DAU / WAU / MAU
**What they measure**: Unique users who perform a qualifying action in a day, week, or month.

**Key decisions**:
- What counts as "active"? A login? A page view? A core action? Define this carefully, because different definitions tell different stories.
- Which timeframe matters most? DAU for daily-use products (messaging, email). WAU for weekly-use products (project management). MAU for less frequent products (tax software, travel booking).

**How to use them**:
- DAU/MAU ratio (stickiness): as a rule of thumb, values above 0.5 indicate a daily habit and values below 0.2 suggest infrequent usage.
- The trend matters more than the absolute number. Is active usage growing, flat, or declining?
- Segment by user type. Power users and casual users behave very differently.
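
The definition of "active" can move stickiness on its own. This minimal sketch computes average DAU over MAU for a trailing window, assuming events arrive as `(user, day, action)` tuples. The 30-day window, action names, and data are hypothetical.

```python
from collections import defaultdict
from datetime import date, timedelta


def stickiness(
    events: list[tuple[str, date, str]],
    qualifying: set[str],
    end: date,
    window_days: int = 30,  # assumption: MAU uses a trailing 30-day window
) -> float:
    """Hypothetical helper: average DAU divided by MAU."""
    start = end - timedelta(days=window_days - 1)
    daily_users = defaultdict(set)
    for user, day, action in events:
        if action in qualifying and start <= day <= end:
            daily_users[day].add(user)  # a set counts each user once per day
    monthly_users = set().union(*daily_users.values())
    if not monthly_users:
        return 0.0
    # Divide by the full window so days with no activity count as zero.
    average_dau = sum(len(users) for users in daily_users.values()) / window_days
    return average_dau / len(monthly_users)


end = date(2024, 1, 30)
days = [end - timedelta(days=offset) for offset in range(30)]
events = (
    [("a", day, "core_action") for day in days]  # every day
    + [("b", day, "core_action") for day in days[:3]]  # three days
    + [("c", day, "login") for day in days]  # logs in daily, never acts
)

print(f"{stickiness(events, {'core_action'}, end):.2f}")  # 0.55
print(f"{stickiness(events, {'core_action', 'login'}, end):.2f}")  # 0.70
```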

### Retention
**What it measures**: Of users who started in period X, what % are still active in period Y?

**Common retention timeframes**:
- D1 (next day): Was the first experience good enough to come back?
- D7 (one week): Did the user establish a habit?
- D30 (one month): Is the user retained long-term?
- D90 (three months): Is this a durable user?

**How to use retention**:
- Plot retention curves by cohort. Look for: initial drop-off (activation problem), steady decline (engagement problem), or flattening (good — you have a stable retained base).
- Compare cohorts over time. Are newer cohorts retaining better than older ones? That means product improvements are working.
- Segment retention by activation behavior. Users who completed onboarding vs those who did not. Users who used feature X vs those who did not.
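
A retention curve is the same calculation repeated at several offsets. This sketch assumes "retained at DN" means active exactly N days after signup; some tools count activity on or after day N instead, which gives higher numbers. The function name and data are hypothetical.

```python
from datetime import date, timedelta
from typing import Optional


def day_n_retention(
    signups: dict[str, date], activity: dict[str, set[date]], n: int, as_of: date
) -> Optional[float]:
    """Hypothetical helper: share of a cohort active exactly n days after signup."""
    offset = timedelta(days=n)
    # Users who have not reached day n yet must not count as lost.
    eligible = [user for user, day in signups.items() if day + offset <= as_of]
    if not eligible:
        return None
    retained = sum(
        (signups[user] + offset) in activity.get(user, set()) for user in eligible
    )
    return retained / len(eligible)


signups = {user: date(2024, 1, 1) for user in "abcd"}
activity = {
    "a": {date(2024, 1, 2), date(2024, 1, 8)},
    "b": {date(2024, 1, 2)},
    "c": {date(2024, 1, 2), date(2024, 1, 8)},
}  # "d" never returned

curve = {n: day_n_retention(signups, activity, n, date(2024, 1, 15)) for n in (1, 7, 30)}
print(curve)  # {1: 0.75, 7: 0.5, 30: None}
```

To compare cohorts or segments, call it once per subset of `signups`.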

### Conversion
**What it measures**: % of users who move from one stage to the next.

**Common conversion funnels**:
- Visitor to signup
- Signup to activation (key value moment)
- Free to paid (trial conversion)
- Trial to paid subscription
- Monthly to annual plan

**How to use conversion**:
- Map the full funnel and measure conversion at each step
- Identify the biggest drop-off points, which are often your highest-leverage improvement opportunities
- Segment conversion by source, plan, user type. Different segments convert very differently.
- Track conversion over time. Is it improving as you iterate on the experience?
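
Mapping the funnel and finding the biggest drop-off can be sketched as follows, assuming each stage count is a subset of the stage before it. The function name, stages, and counts are hypothetical.

```python
def step_conversions(funnel: list[tuple[str, int]]) -> list[tuple[str, float]]:
    """Hypothetical helper: conversion rate between each pair of adjacent stages."""
    return [
        (f"{stage} to {next_stage}", next_count / count)
        for (stage, count), (next_stage, next_count) in zip(funnel, funnel[1:])
    ]


funnel = [("visitor", 10_000), ("signup", 1_200), ("activated", 600), ("paid", 90)]
steps = step_conversions(funnel)

for name, rate in steps:
    print(f"{name}: {rate:.0%}")
# visitor to signup: 12%
# signup to activated: 50%
# activated to paid: 15%

# The lowest step conversion is the biggest relative drop-off.
print(min(steps, key=lambda step: step[1])[0])  # visitor to signup
```

Some steps are naturally low, so compare each rate with its own history or a benchmark before calling it the top opportunity.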

### Activation
**What it measures**: % of new users who reach the moment where they first experience the product's core value.

**Defining activation**:
- Look at retained users vs churned users. What actions did retained users take that churned users did not?
- The activation event should be strongly predictive of long-term retention
- It should be achievable within the first session or first few days
- Examples: created first project, invited a teammate, completed first workflow, connected an integration
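
One way to compare candidate activation events is to check, for each action, how many new users reach it and how retention differs between those who did and those who did not. A minimal sketch, assuming each user is a set of early actions plus a retained flag; the function names and data are hypothetical.

```python
def share(flags: list[bool]) -> float:
    """Fraction of True values, or NaN for an empty group."""
    return sum(flags) / len(flags) if flags else float("nan")


def evaluate_candidate(
    users: list[tuple[set[str], bool]], action: str
) -> tuple[float, float, float]:
    """Hypothetical helper: (reach, retention if done, retention if not done)."""
    did = [retained for actions, retained in users if action in actions]
    did_not = [retained for actions, retained in users if action not in actions]
    return len(did) / len(users), share(did), share(did_not)


users = [
    ({"created_project", "invited_teammate"}, True),
    ({"invited_teammate"}, True),
    ({"created_project"}, True),
    ({"created_project"}, False),
    (set(), False),
    (set(), False),
]

for action in ("created_project", "invited_teammate"):
    reach, kept, kept_without = evaluate_candidate(users, action)
    print(f"{action}: reach {reach:.0%}, retained {kept:.0%} vs {kept_without:.0%}")
# created_project: reach 50%, retained 67% vs 33%
# invited_teammate: reach 33%, retained 100% vs 25%
```

The gap shows the action predicts retention, not that it causes it: motivated users may both take the action and stay.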

**How to use activation**:
- Track activation rate for every signup cohort
- Measure time to activate (faster is almost always better)
- Build onboarding flows that guide users to the activation moment
- A/B test activation flows and measure impact on retention, not just activation rate
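
Activation rate and time to activate come from the same data. This sketch assumes each user is a `(signup time, activation time or None)` pair and that the whole cohort has had the full window to activate. The 7-day window, function name, and data are hypothetical.

```python
from datetime import datetime, timedelta
from statistics import median
from typing import Optional


def activation_stats(
    cohort: list[tuple[datetime, Optional[datetime]]],
    window: timedelta = timedelta(days=7),  # assumption: 7-day activation window
) -> tuple[float, Optional[float]]:
    """Hypothetical helper: (activation rate, median hours to activate)."""
    delays = [
        activated - signed_up
        for signed_up, activated in cohort
        if activated is not None and activated - signed_up <= window
    ]
    hours = [delay.total_seconds() / 3600 for delay in delays]
    return len(delays) / len(cohort), (median(hours) if hours else None)


t0 = datetime(2024, 1, 1)
cohort = [
    (t0, t0 + timedelta(hours=1)),
    (t0, t0 + timedelta(hours=5)),
    (t0, t0 + timedelta(hours=30)),
    (t0, t0 + timedelta(days=10)),  # activated outside the window
    (t0, None),  # never activated
]

print(activation_stats(cohort))  # (0.6, 5.0)
```

A fixed window keeps cohorts comparable, and the median is less sensitive than the mean to a few very slow users.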

## Goal Setting Frameworks

### OKRs (Objectives and Key Results)

**Objectives**: Qualitative, aspirational goals that describe what you want to achieve.
- Inspiring and memorable
- Time-bound (quarterly or annually)
- Directional, not metric-specific

**Key Results**: Quantitative measures that tell you if you achieved the objective.
- Specific and measurable
- Time-bound with a clear target
- Outcome-based, not output-based
- 2-4 Key Results per Objective

**Example**:
```
Objective: Make our product indispensable for daily workflows

Key Results:
- Increase DAU/MAU ratio from 0.35 to 0.50
- Increase D30 retention for new users from 40% to 55%
- Reach >80% task completion rate on 3 core workflows
```

### OKR Best Practices
- Set OKRs that are ambitious but achievable. 70% completion is the target for stretch OKRs.
- Key Results should measure outcomes (user behavior, business results), not outputs (features shipped, tasks completed).
- Do not have too many OKRs. 2-3 objectives with 2-4 KRs each is plenty.
- OKRs should be uncomfortable. If you are confident you will hit all of them, they are not ambitious enough.
- Review OKRs at mid-period. Adjust effort allocation if some KRs are clearly off track.
- Grade OKRs honestly at end of period. 0.0-0.3 = missed, 0.4-0.6 = progress, 0.7-1.0 = achieved.
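
One way to turn a Key Result into a grade is to score linear progress from baseline to target. Linear scoring is an assumption, as are the function name and the end-of-period values; the baselines and targets come from the example OKR above.

```python
def grade_key_result(baseline: float, target: float, actual: float) -> tuple[float, str]:
    """Hypothetical helper: score progress from baseline (0.0) to target (1.0)."""
    progress = (actual - baseline) / (target - baseline)  # assumption: linear scale
    # Clamp to 0-1, then round so every score falls inside one of the bands.
    score = round(min(max(progress, 0.0), 1.0), 1)
    if score <= 0.3:
        return score, "missed"
    if score <= 0.6:
        return score, "progress"
    return score, "achieved"


print(grade_key_result(0.35, 0.50, actual=0.44))  # (0.6, 'progress')
print(grade_key_result(40, 55, actual=52))  # (0.8, 'achieved')
```

The formula also handles reduction goals (target below baseline), because the numerator and denominator change sign together.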

### Setting Metric Targets
- **Baseline**: What is the current value? You need a reliable baseline before setting a target.
- **Benchmark**: What do comparable products achieve? Industry benchmarks provide context.
- **Trajectory**: What is the current trend? If the metric is already improving at 5% per month, a target of 6% per month is not ambitious.
- **Effort**: How much investment are you putting behind this? Bigger bets warrant more ambitious targets.
- **Confidence**: How confident are you in hitting the target? Set a "commit" (high confidence) and a "stretch" (ambitious).
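
To judge whether a target is ambitious, compare it with where the current trajectory lands anyway. A minimal sketch, assuming constant compounding monthly growth; the function names, baseline, and stretch target are hypothetical.

```python
def project(baseline: float, monthly_growth: float, months: int) -> float:
    """Hypothetical helper: value after compounding growth (assumed constant)."""
    return baseline * (1 + monthly_growth) ** months


def required_monthly_growth(baseline: float, target: float, months: int) -> float:
    """Constant monthly growth rate needed to reach target from baseline."""
    return (target / baseline) ** (1 / months) - 1


baseline = 10_000
print(round(project(baseline, 0.05, 3)))  # 11576 (current trend after a quarter)
print(round(project(baseline, 0.06, 3)))  # 11910 (only slightly above trend)
print(f"{required_monthly_growth(baseline, 13_310, 3):.1%}")  # 10.0%
```

The trend projection is a reasonable floor for the "commit" target. The required growth rate shows how far a "stretch" target departs from it.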

## Metric Review Cadences

### Weekly Metrics Check
**Purpose**: Catch issues quickly, monitor experiments, stay in touch with product health.
**Duration**: 15-30 minutes.
**Attendees**: Product manager, optionally the engineering lead.

**What to review**:
- North Star metric: current value, week-over-week change
- Key L1 metrics: any notable movements
- Active experiments: results and statistical significance
- Anomalies: any unexpected spikes or drops
- Alerts: anything that triggered a monitoring alert

**Action**: If something looks off, investigate. Otherwise, note it and move on.

### Monthly Metrics Review
**Purpose**: Deeper analysis of trends, progress against goals, strategic implications.
**Duration**: 30-60 minutes.
**Attendees**: Product team, key stakeholders.

**What to review**:
- Full L1 metric scorecard with month-over-month trends
- Progress against quarterly OKR targets
- Cohort analysis: are newer cohorts performing better?
- Feature adoption: how are recent launches performing?
- Segment analysis: any divergence between user segments?

**Action**: Identify 1-3 areas to investigate or invest in. Update priorities if metrics reveal new information.

### Quarterly Business Review
**Purpose**: Strategic assessment of product performance, goal-setting for next quarter.
**Duration**: 60-90 minutes.
**Attendees**: Product, engineering, design, leadership.

**What to review**:
- OKR scoring for the quarter
- Trend analysis for all L1 metrics over the quarter
- Year-over-year comparisons
- Competitive context: market changes and competitor movements
- What worked and what did not

**Action**: Set OKRs for next quarter. Adjust product strategy based on what the data shows.

## Dashboard Design Principles

### Effective Product Dashboards
A good dashboard answers the question "How is the product doing?" at a glance.

**Principles**:

1. **Start with the question, not the data**. What decisions does this dashboard support? Design backwards from the decision.

2. **Hierarchy of information**. The most important metric should be the most visually prominent. North Star at the top, L1 metrics next, L2 metrics available on drill-down.

3. **Context over numbers**. A number without context is meaningless. Always show: current value, comparison (previous period, target, benchmark), trend direction.

4. **Fewer metrics, more insight**. A dashboard with 50 metrics helps no one. Focus on 5-10 that matter. Put everything else in a detailed report.

5. **Consistent time periods**. Use the same time period for all metrics on a dashboard. Mixing daily and monthly metrics creates confusion.

6. **Visual status indicators**. Use color to indicate health at a glance:
   - Green: on track or improving
   - Yellow: needs attention or flat
   - Red: off track or declining

7. **Actionability**. Every metric on the dashboard should be something the team can influence. If you cannot act on it, it does not belong on the product dashboard.

### Dashboard Layout

**Top row**: North Star metric with trend line and target.

**Second row**: L1 metrics scorecard, showing current value, change, target, and status for each key metric.

**Third row**: Key funnels or conversion metrics, shown as a visual funnel with drop-off at each stage.

**Fourth row**: Recent experiments and launches, including active A/B tests and early metrics for recent feature launches.

**Bottom / drill-down**: L2 metrics, segment breakdowns, and detailed time series for investigation.

### Dashboard Anti-Patterns
- **Vanity metrics**: Metrics that always go up but do not indicate health (total signups ever, total page views)
- **Too many metrics**: Dashboards that require scrolling. If it does not fit on one screen, cut metrics.
- **No comparison**: Raw numbers without context (current value with no previous period or target)
- **Stale dashboards**: Metrics that have not been updated or reviewed in months
- **Output dashboards**: Measuring team activity (tickets closed, PRs merged) instead of user and business outcomes
- **One dashboard for all audiences**: Executives, PMs, and engineers need different views. One size does not fit all.

### Alerting
Set alerts for metrics that require immediate attention:

- **Threshold alerts**: Metric crosses a critical threshold (for example, error rate > 1% or conversion < 5%)
- **Trend alerts**: Metric shows a sustained decline over multiple days or weeks
- **Anomaly alerts**: Metric deviates significantly from expected range
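
The three alert types can be sketched as simple checks. This is one possible reading: "sustained" is assumed to mean three consecutive declines, and "significantly" is assumed to mean a z-score above 3 against recent history. The function names and sample values are hypothetical.

```python
from statistics import mean, stdev
from typing import Optional


def threshold_alert(
    value: float, low: Optional[float] = None, high: Optional[float] = None
) -> bool:
    """Fire when the value falls outside either configured bound."""
    return (low is not None and value < low) or (high is not None and value > high)


def trend_alert(series: list[float], periods: int = 3) -> bool:
    """Fire after `periods` consecutive declines (assumption: 3)."""
    recent = series[-(periods + 1):]
    return len(recent) == periods + 1 and all(
        later < earlier for earlier, later in zip(recent, recent[1:])
    )


def anomaly_alert(history: list[float], value: float, z_limit: float = 3.0) -> bool:
    """Fire when the value is over z_limit standard deviations from the mean."""
    center, spread = mean(history), stdev(history)  # needs 2+ history points
    if spread == 0:
        return value != center
    return abs(value - center) / spread > z_limit


print(threshold_alert(0.012, high=0.01))  # True: error rate above 1%
print(trend_alert([5.6, 5.5, 5.3, 5.2]))  # True: three declines in a row
print(anomaly_alert([100, 102, 98, 101, 99], 120))  # True
print(anomaly_alert([100, 102, 98, 101, 99], 101))  # False
```

For metrics with a weekly pattern, build `history` from the same weekday so normal weekend dips do not fire the anomaly alert.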

**Alert hygiene**:
- Every alert should be actionable. If you cannot do anything about it, do not alert on it.
- Review and tune alerts regularly. Too many false positives and people ignore all alerts.
- Define an owner for each alert. Who responds when it fires?
- Set appropriate severity levels. Not everything is P0.

## Output Format

Use a table with clear status indicators for the scorecard. Keep the summary tight: the reader should get the essential story in 30 seconds.

## Tips

- Start with the "so what": lead with the most important finding in the review.
- Absolute numbers without context are useless. Always show comparisons (vs previous period, vs target, vs benchmark).
- Be careful about attribution. Correlation is not causation. If a metric moved, acknowledge uncertainty about why.
- Segment analysis often reveals that an aggregate metric masks important differences. A flat overall number might hide one segment growing and another shrinking.
- Not all metric movements matter. Small fluctuations are noise. Focus attention on meaningful changes.
- If a metric is missing its target, do not just report the miss. Recommend what to do about it.
- Metrics reviews should drive decisions. If the review does not lead to at least one action, it was not useful.
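
For rate metrics, a two-proportion z-test is one quick way to separate noise from a meaningful change. This sketch assumes independent samples large enough for the normal approximation; the function name, the 0.05 cutoff, and the counts are hypothetical.

```python
from math import sqrt
from statistics import NormalDist

ALPHA = 0.05  # assumption: conventional significance cutoff


def two_proportion_p_value(hits_a: int, total_a: int, hits_b: int, total_b: int) -> float:
    """Hypothetical helper: two-sided p-value for a difference in two rates."""
    pooled = (hits_a + hits_b) / (total_a + total_b)  # rate if nothing changed
    standard_error = sqrt(pooled * (1 - pooled) * (1 / total_a + 1 / total_b))
    z = (hits_b / total_b - hits_a / total_a) / standard_error
    return 2 * (1 - NormalDist().cdf(abs(z)))


# The same move from 5.0% to 5.5%, at two sample sizes.
print(two_proportion_p_value(50, 1_000, 55, 1_000) < ALPHA)  # False
print(two_proportion_p_value(5_000, 100_000, 5_500, 100_000) < ALPHA)  # True
```

A significant result says the change is unlikely to be sampling noise. It does not say why the metric moved or whether the change is large enough to act on.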
