---
name: roadmap-update
description: Update, create, or reprioritize your product roadmap. Use when adding a new initiative and deciding what moves to make room, shifting priorities after new information comes in, moving timelines due to a dependency slip, or building a Now/Next/Later view from scratch.
argument-hint: "<update description>"
---

# Roadmap Update

> If you see unfamiliar placeholders or need to check which tools are connected, see [CONNECTORS.md](../../CONNECTORS.md).

Update, create, or reprioritize a product roadmap.

## Usage

```
/roadmap-update $ARGUMENTS
```

## Workflow

### 1. Understand Current State

If **~~project tracker** is connected:
- Pull current roadmap items with their statuses, assignees, and dates
- Identify items that are overdue, at risk, or recently completed
- Surface any items without clear owners or dates

If no project tracker is connected:
- Ask the user to describe their current roadmap or paste/upload it
- Accept any format: list, table, spreadsheet, screenshot, or prose description
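
Once the items are in a structured form, the overdue, at-risk, recently completed, and missing owner/date checks could look like the sketch below. The `Item` fields, the `triage` helper, the 14-day "recent" window, and the sample items are all assumptions for illustration, not a real tracker schema.

```python
from dataclasses import dataclass
from datetime import date
from typing import Optional


@dataclass
class Item:
    # Hypothetical fields: map these from whatever the tracker or user provides.
    name: str
    status: str
    owner: Optional[str] = None
    due: Optional[date] = None
    completed_on: Optional[date] = None


def triage(items, today, recent_days=14):  # 14 days is an assumed window
    """Group item names by the kind of attention they need."""
    report = {"overdue": [], "at_risk": [], "recent": [], "no_owner": [], "no_date": []}
    for item in items:
        if item.status == "completed":
            if item.completed_on and (today - item.completed_on).days <= recent_days:
                report["recent"].append(item.name)
            continue  # finished work cannot be overdue
        if item.status == "cut":
            continue  # cut work needs no follow-up
        if item.due is None:
            report["no_date"].append(item.name)
        elif item.due < today:
            report["overdue"].append(item.name)
        if item.status in ("at risk", "blocked"):
            report["at_risk"].append(item.name)
        if not item.owner:
            report["no_owner"].append(item.name)
    return report


# Made-up sample data.
items = [
    Item("SSO", "in progress", "Dana", date(2025, 3, 14)),
    Item("Audit log", "blocked", None, date(2025, 4, 11)),
    Item("Onboarding", "completed", "Lee", date(2025, 3, 10), date(2025, 3, 10)),
    Item("Export", "not started", "Sam"),
]
report = triage(items, today=date(2025, 3, 17))
print(report["overdue"], report["no_owner"])  # ['SSO'] ['Audit log']
```

An item can land in more than one group, as the blocked and unowned "Audit log" does here.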

### 2. Determine the Operation

Ask what the user wants to do:

**Add item**: Add a new feature, initiative, or work item to the roadmap
- Gather: name, description, priority, estimated effort, target timeframe, owner, dependencies
- Suggest where it fits based on current priorities and capacity

**Update status**: Change the status of existing items
- Options: not started, in progress, at risk, blocked, completed, cut
- For "at risk" or "blocked": ask for the blocker and mitigation plan

**Reprioritize**: Change the order or priority of items
- Ask what changed (new information, strategy shift, resource change, customer feedback)
- Apply a prioritization framework if helpful (see **Prioritization Frameworks** below for RICE, MoSCoW, ICE, and value vs effort)
- Show before/after comparison

**Move timeline**: Shift dates for items
- Ask why (scope change, dependency slip, resource constraint)
- Identify downstream impacts on dependent items
- Flag items that move past hard deadlines

**Create new roadmap**: Build a roadmap from scratch
- Ask about the timeframe (quarter, half, year)
- Ask which format the user prefers (Now/Next/Later, quarterly columns, OKR-aligned); see **Roadmap Frameworks** below
- Gather the list of initiatives to include
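
For the **Move timeline** operation, downstream impact can be estimated by pushing a delay through the dependency graph. This is a minimal sketch assuming finish-to-start dependencies with no cycles; the `shift_timeline` helper, the field names, and the dates are hypothetical.

```python
from collections import deque
from datetime import date, timedelta


def shift_timeline(items, name, delay):
    """Delay one item, push its dependents, and report missed hard deadlines.

    Assumes an item cannot start before its dependencies end, and no cycles.
    """
    plan = {n: dict(item) for n, item in items.items()}  # leave the input intact
    plan[name]["start"] += delay
    plan[name]["end"] += delay
    moved, queue = {name}, deque([name])
    while queue:
        upstream = queue.popleft()
        for n, item in plan.items():
            # Existing slack absorbs the delay; push only by what is left over.
            if upstream in item["deps"] and item["start"] < plan[upstream]["end"]:
                push = plan[upstream]["end"] - item["start"]
                item["start"] += push
                item["end"] += push
                moved.add(n)
                queue.append(n)
    missed = sorted(
        n for n in moved
        if plan[n]["deadline"] and plan[n]["end"] > plan[n]["deadline"]
    )
    return plan, sorted(moved - {name}), missed


# Made-up sample data.
items = {
    "Auth API": {"start": date(2025, 3, 3), "end": date(2025, 3, 28),
                 "deps": [], "deadline": None},
    "SSO": {"start": date(2025, 3, 31), "end": date(2025, 4, 25),
            "deps": ["Auth API"], "deadline": date(2025, 4, 30)},
    "Audit log": {"start": date(2025, 5, 12), "end": date(2025, 5, 30),
                  "deps": ["SSO"], "deadline": None},
}
plan, downstream, missed = shift_timeline(items, "Auth API", timedelta(days=14))
print(downstream, missed, plan["SSO"]["end"])  # ['SSO'] ['SSO'] 2025-05-06
```

"Audit log" does not move because the gap before its start date absorbs the slip.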

### 3. Generate Roadmap Summary

Produce a roadmap view with:

#### Status Overview
Quick summary: X items in progress, Y completed this period, Z at risk.

#### Roadmap Items
For each item, show:
- Name and one-line description
- Status label from **Output Format** below (Done / On Track / At Risk / Blocked / Not Started)
- Target timeframe or date
- Owner
- Key dependencies

Group items by one of:
- Timeframe (Now / Next / Later) or quarter, depending on the format
- Theme or goal, if the user prefers

#### Risks and Dependencies
- Items that are blocked or at risk, with details
- Cross-team dependencies and their status
- Items approaching hard deadlines

#### Changes This Update
If this is an update to an existing roadmap, summarize what changed:
- Items added, removed, or reprioritized
- Timeline shifts
- Status changes
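
One way to derive this summary is to diff the roadmap before and after the update. The sketch below assumes each roadmap is keyed by a stable item name; the `priority`, `target`, and `status` field names, the `diff_roadmaps` helper, and the sample items are hypothetical.

```python
def diff_roadmaps(before, after):
    """Summarize what changed between two roadmaps keyed by item name."""
    changes = {
        "added": sorted(after.keys() - before.keys()),
        "removed": sorted(before.keys() - after.keys()),
        "reprioritized": [],
        "timeline": [],
        "status": [],
    }
    # Assumed field names, mapped to the change category they feed.
    buckets = {"priority": "reprioritized", "target": "timeline", "status": "status"}
    for name in sorted(before.keys() & after.keys()):
        for field, bucket in buckets.items():
            old, new = before[name][field], after[name][field]
            if old != new:
                changes[bucket].append((name, old, new))
    return changes


# Made-up sample data.
before = {
    "SSO": {"priority": 1, "target": "Q1", "status": "in progress"},
    "Export": {"priority": 2, "target": "Q2", "status": "not started"},
}
after = {
    "SSO": {"priority": 1, "target": "Q2", "status": "at risk"},
    "Audit log": {"priority": 2, "target": "Q2", "status": "not started"},
}
changes = diff_roadmaps(before, after)
print(changes["timeline"])  # [('SSO', 'Q1', 'Q2')]
```

A renamed item shows up as one removal plus one addition, so key on a ticket ID when one is available.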

### 4. Follow Up

After generating the roadmap:
- Offer to format for a specific audience (executive summary, engineering detail, customer-facing)
- Offer to draft communication about roadmap changes
- If a project tracker is connected, offer to update ticket statuses

## Roadmap Frameworks

### Now / Next / Later
The simplest and often most effective roadmap format:

- **Now** (current sprint/month): Committed work. High confidence in scope and timeline. These are the things the team is actively building.
- **Next** (next 1-3 months): Planned work. Good confidence in what, less confidence in exactly when. Scoped and prioritized but not yet started.
- **Later** (3-6+ months): Directional. These are strategic bets and opportunities we intend to pursue, but scope and timing are flexible.

When to use: Most teams, most of the time. Especially good for communicating externally or to leadership because it avoids false precision on dates.
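
A rough way to sort items into the three columns is sketched below. The `horizon` helper, its inputs, and the exact cutoffs at one and three months are assumptions read from the ranges above; real placement is a judgment call.

```python
def horizon(months_out, committed):
    """Place an item in Now, Next, or Later (assumed cutoffs: 1 and 3 months)."""
    if months_out is None or months_out >= 3:
        return "Later"  # undated or far-off work is directional
    if months_out < 1 and committed:
        return "Now"  # Now requires commitment, not just a near date
    return "Next"


# Made-up items: name -> (months until work happens, committed?)
backlog = {
    "SSO": (0, True),
    "Audit log": (0.5, False),
    "Export": (2, True),
    "Mobile app": (None, False),
}
columns = {name: horizon(*args) for name, args in backlog.items()}
print(columns)
# {'SSO': 'Now', 'Audit log': 'Next', 'Export': 'Next', 'Mobile app': 'Later'}
```

Near-term work that is not yet committed falls to Next, which keeps Now limited to high-confidence items.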

### Quarterly Themes
Organize the roadmap around 2-3 themes per quarter:

- Each theme represents a strategic area of investment (e.g., "Enterprise readiness", "Activation improvements", "Platform extensibility")
- Under each theme, list the specific initiatives planned
- Themes should map to company or team OKRs
- This format makes it easy to explain WHY you are building what you are building

When to use: When you need to show strategic alignment. Good for planning meetings and executive communication.

### OKR-Aligned Roadmap
Map roadmap items directly to Objectives and Key Results:

- Start with the team's OKRs for the period
- Under each Key Result, list the initiatives that will move that metric
- Include the expected impact of each initiative on the Key Result
- This creates a clear, accountable link between what you build and what you measure

When to use: Organizations that run on OKRs. Good for ensuring every initiative has a clear "why" tied to measurable outcomes.
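
Listing expected impact per initiative also allows a quick check on whether the plan can plausibly hit the Key Result. This sketch assumes impacts are additive, which is optimistic when initiatives target the same users; the `kr_coverage` helper and all numbers are hypothetical.

```python
def kr_coverage(baseline, target, initiatives):
    """Compare a Key Result's gap with the planned impact (assumed additive)."""
    gap = target - baseline
    planned = sum(initiatives.values())
    return {"gap": gap, "planned": planned, "uncovered": gap - planned}


# Made-up Key Result: raise activation from 40% to 50%.
# Expected impacts are in percentage points.
coverage = kr_coverage(40, 50, {"Guided setup": 4, "Starter templates": 3})
print(coverage)  # {'gap': 10, 'planned': 7, 'uncovered': 3}
```

The three uncovered points suggest either adding an initiative under this Key Result or revisiting the target.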

### Timeline / Gantt View
Calendar-based view with items on a timeline:

- Shows start dates, end dates, and durations
- Visualizes parallelism and sequencing
- Good for identifying resource conflicts
- Shows dependencies between items

When to use: Execution planning with engineering and identifying scheduling conflicts. NOT good for communicating externally, because exact dates imply more precision than the plan has.
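
Resource conflicts in this view amount to overlapping date ranges with the same owner. A minimal sketch, assuming one owner per item and inclusive start and end dates; the `find_conflicts` helper and the schedule are hypothetical.

```python
from datetime import date
from itertools import combinations


def find_conflicts(schedule):
    """Return (owner, item, item) for same-owner items whose dates overlap."""
    conflicts = []
    for a, b in combinations(schedule, 2):
        name_a, owner_a, start_a, end_a = a
        name_b, owner_b, start_b, end_b = b
        # Inclusive ranges overlap when each starts on or before the other ends.
        if owner_a == owner_b and start_a <= end_b and start_b <= end_a:
            conflicts.append((owner_a, name_a, name_b))
    return conflicts


# Made-up schedule: (item, owner, start, end)
schedule = [
    ("SSO", "Dana", date(2025, 3, 3), date(2025, 3, 28)),
    ("Onboarding", "Lee", date(2025, 3, 10), date(2025, 4, 4)),
    ("Audit log", "Dana", date(2025, 3, 24), date(2025, 4, 11)),
]
print(find_conflicts(schedule))  # [('Dana', 'SSO', 'Audit log')]
```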

## Prioritization Frameworks

### RICE Score
Score each initiative on four dimensions, then calculate RICE = (Reach × Impact × Confidence) / Effort.

- **Reach**: How many users/customers will this affect in a given time period? Use concrete numbers (e.g., "500 users per quarter").
- **Impact**: How much will this improve the target outcome for each person reached? Score on a scale: 3 = massive, 2 = high, 1 = medium, 0.5 = low, 0.25 = minimal.
- **Confidence**: How confident are we in the reach and impact estimates? 100% = high confidence (backed by data), 80% = medium (some evidence), 50% = low (gut feel). Enter it in the formula as a fraction (80% = 0.8).
- **Effort**: How many person-months of work? Include engineering, design, and any other functions.

When to use: When you need a quantitative, defensible prioritization. Good for comparing a large backlog of initiatives. Less good for strategic bets where impact is hard to estimate.
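
A small sketch of RICE scoring and ranking follows. The formula and scales come from the definitions above; the `rice` helper, the initiative names, and their numbers are made up for illustration.

```python
def rice(reach, impact, confidence, effort):
    """RICE = (Reach x Impact x Confidence) / Effort, confidence as a fraction."""
    if effort <= 0:
        raise ValueError("effort must be positive (person-months)")
    return reach * impact * confidence / effort


# Made-up backlog: (users per quarter, impact, confidence, person-months)
backlog = {
    "SSO": (500, 2, 0.8, 4),
    "Dark mode": (2000, 0.5, 0.5, 2),
    "Audit log": (150, 3, 1.0, 3),
}
scores = {name: rice(*inputs) for name, inputs in backlog.items()}
ranked = sorted(scores, key=scores.get, reverse=True)
for name in ranked:
    print(f"{name}: {scores[name]:.0f}")
# Dark mode: 250
# SSO: 200
# Audit log: 150
```

Scores are only comparable when Reach uses the same time period for every initiative. Note how a wide-reach, low-impact item can outrank a high-impact one.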

### MoSCoW
Categorize items into Must have, Should have, Could have, Won't have:

- **Must have**: The roadmap is a failure without these. Non-negotiable commitments.
- **Should have**: Important and expected, but delivery is viable without them.
- **Could have**: Desirable but clearly lower priority. Include only if capacity allows.
- **Won't have**: Explicitly out of scope for this period. Important to list for clarity.

When to use: Scoping a release or quarter. Negotiating with stakeholders about what fits. Good for forcing prioritization conversations.
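
The categories can drive a simple scoping pass against capacity. The sketch below uses a greedy fill in category order, which is one possible approach rather than part of MoSCoW itself; the `scope_release` helper, the person-week unit, and the items are assumptions.

```python
def scope_release(items, capacity):
    """Greedy fill (assumed approach): all Musts, then Shoulds and Coulds that fit."""
    used = sum(effort for _, category, effort in items if category == "Must")
    if used > capacity:
        raise ValueError("Must haves exceed capacity; renegotiate scope or dates")
    included = [name for name, category, _ in items if category == "Must"]
    for tier in ("Should", "Could"):
        for name, category, effort in items:
            if category == tier and used + effort <= capacity:
                included.append(name)
                used += effort
    # Won't haves and anything that did not fit are listed explicitly.
    excluded = [name for name, _, _ in items if name not in included]
    return included, excluded


# Made-up items: (name, category, person-weeks)
items = [
    ("SSO", "Must", 4),
    ("Billing fix", "Must", 3),
    ("Audit log", "Should", 2),
    ("Dark mode", "Could", 3),
    ("Mobile app", "Won't", 1),
]
included, excluded = scope_release(items, capacity=10)
print(included)  # ['SSO', 'Billing fix', 'Audit log']
print(excluded)  # ['Dark mode', 'Mobile app']
```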

### ICE Score
Simpler than RICE. Score each item 1-10 on three dimensions:

- **Impact**: How much will this move the target metric?
- **Confidence**: How confident are we in the impact estimate?
- **Ease**: How easy is this to implement? (Inverse of effort: higher = easier)

ICE Score = Impact × Confidence × Ease

When to use: Quick prioritization of a feature backlog. Good for early-stage products or when you do not have enough data for RICE.
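
A minimal sketch of ICE scoring, using the 1-10 scale and the product formula above. The `ice` helper and the sample ratings are hypothetical.

```python
def ice(impact, confidence, ease):
    """ICE = Impact x Confidence x Ease, each rated 1-10."""
    if not all(1 <= rating <= 10 for rating in (impact, confidence, ease)):
        raise ValueError("each rating must be between 1 and 10")
    return impact * confidence * ease


# Made-up ratings: (impact, confidence, ease)
ideas = {"Referral flow": (8, 5, 6), "Empty-state copy": (6, 9, 9)}
scores = {name: ice(*ratings) for name, ratings in ideas.items()}
print(scores)  # {'Referral flow': 240, 'Empty-state copy': 486}
```

Because the ratings are multiplied, scores range from 1 to 1000 and one low rating pulls the total down sharply.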

### Value vs Effort Matrix
Plot initiatives on a 2x2 matrix:

- **High value, Low effort** (Quick wins): Do these first.
- **High value, High effort** (Big bets): Plan these carefully. Worth the investment but need proper scoping.
- **Low value, Low effort** (Fill-ins): Do these when you have spare capacity.
- **Low value, High effort** (Money pits): Do not do these. Remove from the backlog.

When to use: Visual prioritization in team planning sessions. Good for building shared understanding of tradeoffs.
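
The matrix can be sketched as a lookup on two ratings. The 1-10 scale, the cutoff of 6 for "high", the `quadrant` helper, and the sample ratings are assumptions; teams usually place items by discussion.

```python
def quadrant(value, effort, high=6):  # 1-10 scale and cutoff are assumed
    """Name the value-vs-effort quadrant for one initiative."""
    names = {
        (True, False): "Quick win",   # high value, low effort
        (True, True): "Big bet",      # high value, high effort
        (False, False): "Fill-in",    # low value, low effort
        (False, True): "Money pit",   # low value, high effort
    }
    return names[(value >= high, effort >= high)]


# Made-up ratings: (value, effort)
ratings = {"SSO": (9, 8), "Empty-state copy": (7, 2), "Legacy importer": (3, 9)}
placed = {name: quadrant(*pair) for name, pair in ratings.items()}
print(placed["Legacy importer"])  # Money pit
```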

## Dependency Mapping

### Identifying Dependencies
Look for dependencies across these categories:

- **Technical dependencies**: Feature B requires infrastructure work from Feature A
- **Team dependencies**: Feature requires work from another team (design, platform, data)
- **External dependencies**: Waiting on a vendor, partner, or third-party integration
- **Knowledge dependencies**: Need research or investigation results before starting
- **Sequential dependencies**: Must ship Feature A before starting Feature B (shared code, user flow)

### Managing Dependencies
- List all dependencies explicitly in the roadmap
- Assign an owner to each dependency (who is responsible for resolving it)
- Set a "need by" date: when does the dependent item need this resolved?
- Build buffer around dependencies, since they are the highest-risk items on any roadmap
- Flag cross-team dependencies early, since they require coordination
- Have a contingency plan: what do you do if the dependency slips?
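
These practices can be turned into a per-dependency checklist. A minimal sketch, where the field names, the `check_dependency` helper, the 7-day minimum buffer, and the sample record are all assumptions.

```python
from datetime import date


def check_dependency(dep, min_buffer_days=7):  # 7 days is an assumed buffer
    """Return warning flags for one dependency record."""
    flags = []
    if not dep["owner"]:
        flags.append("no owner")
    # Slack is the time between expected delivery and the "need by" date.
    slack = (dep["need_by"] - dep["expected"]).days
    if slack < 0:
        flags.append("late")
    elif slack < min_buffer_days:
        flags.append("thin buffer")
    if dep["provider_team"] != dep["consumer_team"]:
        flags.append("cross-team")
    if not dep["contingency"]:
        flags.append("no contingency")
    return flags


# Made-up dependency record.
auth_api = {
    "owner": "Priya",
    "need_by": date(2025, 4, 1),
    "expected": date(2025, 3, 28),
    "provider_team": "Platform",
    "consumer_team": "Growth",
    "contingency": None,
}
print(check_dependency(auth_api))  # ['thin buffer', 'cross-team', 'no contingency']
```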

### Reducing Dependencies
- Can you build a simpler version that avoids the dependency?
- Can you parallelize by using an interface contract or mock?
- Can you sequence differently to move the dependency earlier?
- Can you absorb the work into your team to remove the cross-team coordination?

## Capacity Planning

### Estimating Capacity
- Start with the number of engineers and the time period
- Subtract known overhead: meetings, on-call rotations, interviews, holidays, PTO
- A common rule of thumb: engineers spend 60-70% of their time on planned feature work
- Factor in ramp-up time for new team members
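
A worked sketch of this arithmetic in person-weeks follows. It treats the 60-70% rule of thumb as a sanity check on the result rather than a second discount, which is an interpretation; the `net_capacity` helper, the team size, the overhead figures, and the 50% ramp productivity are assumptions.

```python
def net_capacity(engineers, weeks, overhead, new_members=0,
                 ramp_weeks=0, ramp_productivity=0.5):  # 0.5 is assumed
    """Return (gross, net) capacity in person-weeks."""
    gross = engineers * weeks
    # New members are counted in `engineers` but deliver less while ramping.
    ramp_loss = new_members * ramp_weeks * (1 - ramp_productivity)
    return gross, gross - sum(overhead.values()) - ramp_loss


# Made-up overhead for the whole team over one quarter, in person-weeks.
overhead = {"PTO and holidays": 9, "on-call": 6, "meetings": 8, "interviews": 2}
gross, net = net_capacity(6, 13, overhead, new_members=1, ramp_weeks=6)
print(gross, net, f"{net / gross:.0%}")  # 78 50.0 64%
```

A result far above 70% of gross capacity often means some overhead was left out.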

### Allocating Capacity
A healthy allocation for most product teams:

- **70% planned features**: Roadmap items that advance strategic goals
- **20% technical health**: Tech debt, reliability, performance, developer experience
- **10% unplanned**: Buffer for urgent issues, quick wins, and requests from other teams

Adjust ratios based on team context:
- New product: more feature work, less tech debt
- Mature product: more tech debt and reliability investment
- Post-incident: more reliability work, fewer features
- Rapid growth: more scalability and performance
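
The split can be applied to a capacity figure as sketched below. The 70/20/10 default comes from the list above; the `allocate` helper, the 50 person-week input, and the 55/35/10 post-incident mix are illustrative assumptions.

```python
DEFAULT_SPLIT = {"features": 70, "technical health": 20, "unplanned": 10}


def allocate(capacity, split=DEFAULT_SPLIT):
    """Divide capacity (person-weeks) by percentage buckets that sum to 100."""
    if sum(split.values()) != 100:
        raise ValueError("percentages must sum to 100")
    return {bucket: capacity * pct / 100 for bucket, pct in split.items()}


# Assumed mix that shifts effort from features to reliability.
post_incident = {"features": 55, "technical health": 35, "unplanned": 10}

print(allocate(50))  # {'features': 35.0, 'technical health': 10.0, 'unplanned': 5.0}
print(allocate(50, post_incident)["features"])  # 27.5
```

Only the features bucket is available for roadmap commitments.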

### Capacity vs Ambition
- If roadmap commitments exceed capacity, something must give
- Solve capacity problems by cutting scope, not by pretending people can do more
- When adding to the roadmap, always ask: "What comes off?"
- It is better to commit to fewer things and deliver reliably than to overcommit and disappoint
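
A starting answer to "What comes off?" can be sketched by dropping the lowest-scoring items until the plan fits. This assumes each item has a priority score (RICE, for example) and ignores dependencies; the `what_comes_off` helper and the numbers are hypothetical.

```python
def what_comes_off(committed, new_item, capacity):
    """Add an item, then cut the lowest-scoring work until effort fits capacity."""
    plan = sorted(committed + [new_item], key=lambda i: i["score"], reverse=True)
    cut = []
    while plan and sum(item["effort"] for item in plan) > capacity:
        cut.append(plan.pop())  # the last item has the lowest score
    return [item["name"] for item in plan], [item["name"] for item in cut]


# Made-up items; effort is in person-weeks.
committed = [
    {"name": "SSO", "effort": 15, "score": 250},
    {"name": "Onboarding", "effort": 12, "score": 200},
    {"name": "Export", "effort": 8, "score": 90},
]
request = {"name": "Audit log", "effort": 6, "score": 180}
keep, cut = what_comes_off(committed, request, capacity=35)
print(keep, cut)  # ['SSO', 'Onboarding', 'Audit log'] ['Export']
```

If the new request scores lowest, it is the item that comes off. Treat the result as a proposal to discuss with the user.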

## Communicating Roadmap Changes

### When the Roadmap Changes
Common triggers for roadmap changes:
- New strategic priority from leadership
- Customer feedback or research that changes priorities
- Technical discovery that changes estimates
- Dependency slip from another team
- Resource change (team grows or shrinks, key person leaves)
- Competitive move that requires response

### How to Communicate Changes
1. **Acknowledge the change**: Be direct about what is changing and why
2. **Explain the reason**: What new information drove this decision?
3. **Show the tradeoff**: What was deprioritized to make room? Or what is slipping?
4. **Show the new plan**: Updated roadmap with the changes reflected
5. **Acknowledge impact**: Who is affected and how? Stakeholders who were expecting deprioritized items need to hear it directly.

### Avoiding Roadmap Whiplash
- Do not change the roadmap for every piece of new information. Have a threshold for change.
- Batch roadmap updates at natural cadences (monthly, quarterly) unless something is truly urgent.
- Distinguish between "roadmap change" (strategic reprioritization) and "scope adjustment" (normal execution refinement).
- Track how often the roadmap changes. Frequent changes may signal unclear strategy, not good responsiveness.

## Output Format

Use a clear, scannable format. Tables work well for roadmap items. Use text status labels: **Done**, **On Track**, **At Risk**, **Blocked**, **Not Started**.
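
One possible rendering of such a table is sketched below. Mapping "completed" to **Done** and "in progress" to **On Track**, leaving cut items out, the column choice, the `render_table` helper, and the sample rows are all assumptions.

```python
# Assumed mapping from update statuses to display labels.
LABELS = {
    "completed": "Done",
    "in progress": "On Track",
    "at risk": "At Risk",
    "blocked": "Blocked",
    "not started": "Not Started",
}


def render_table(items):
    """Render roadmap items as a Markdown table, skipping cut items."""
    rows = ["| Item | Status | Target | Owner | Dependencies |", "|---|---|---|---|---|"]
    for item in items:
        if item["status"] == "cut":
            continue
        deps = ", ".join(item["deps"]) or "None"
        label = LABELS[item["status"]]
        rows.append(
            f"| {item['name']} | **{label}** | {item['target']} | {item['owner']} | {deps} |"
        )
    return "\n".join(rows)


# Made-up sample data.
items = [
    {"name": "SSO", "status": "at risk", "target": "Now", "owner": "Dana", "deps": ["Auth API"]},
    {"name": "Export", "status": "not started", "target": "Next", "owner": "Sam", "deps": []},
]
print(render_table(items))
# | Item | Status | Target | Owner | Dependencies |
# |---|---|---|---|---|
# | SSO | **At Risk** | Now | Dana | Auth API |
# | Export | **Not Started** | Next | Sam | None |
```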

## Tips

- A roadmap is a communication tool, not a project plan. Keep it at the level of themes and outcomes, not tasks.
- When reprioritizing, always ask what changed. Priority shifts should be driven by new information, not whim.
- Flag capacity issues early. If the roadmap has more work than the team can handle, say so.
- Dependencies are the biggest risk to roadmaps. Surface them explicitly.
- If the user asks to add something, always ask what comes off or moves. Roadmaps are zero-sum against capacity.
