---
name: sprint-planning
description: Plan a sprint — scope work, estimate capacity, set goals, and draft a sprint plan. Use when kicking off a new sprint, sizing a backlog against team availability (accounting for PTO and meetings), deciding what's P0 vs. stretch, or handling carryover from the last sprint.
argument-hint: "[sprint name or date range]"
---

# /sprint-planning

> If you see unfamiliar placeholders or need to check which tools are connected, see [CONNECTORS.md](../../CONNECTORS.md).

Plan a sprint by scoping work, estimating capacity, and setting clear goals.

## Usage

```
/sprint-planning $ARGUMENTS
```

## How It Works

```
┌─────────────────────────────────────────────────────────────────┐
│                         SPRINT PLANNING                         │
├─────────────────────────────────────────────────────────────────┤
│  STANDALONE (always works)                                      │
│  ✓ Define sprint goals and success criteria                     │
│  ✓ Estimate team capacity (accounting for PTO, meetings)        │
│  ✓ Scope and prioritize backlog items                           │
│  ✓ Identify dependencies and risks                              │
│  ✓ Generate sprint plan document                                │
├─────────────────────────────────────────────────────────────────┤
│  SUPERCHARGED (when you connect your tools)                     │
│  + Project tracker: Pull backlog, create sprint, assign items   │
│  + Calendar: Account for PTO and meetings in capacity           │
│  + Chat: Share sprint plan with the team                        │
└─────────────────────────────────────────────────────────────────┘
```

## What I Need From You

- **Team**: Who's on the team, and what's each person's availability this sprint?
- **Sprint length**: How many days or weeks?
- **Backlog**: What's prioritized? (Pull from tracker, paste, or describe)
- **Carryover**: Anything unfinished from last sprint?
- **Dependencies**: Anything blocked on other teams?
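
The team and sprint-length answers feed the capacity estimate. Here is a minimal sketch of that arithmetic, assuming an 8-hour day and one point per available day. Both rates, the `Member` fields, the function names, and the sample team are hypothetical; swap in your team's own numbers.

```python
from dataclasses import dataclass

HOURS_PER_DAY = 8     # assumption: length of a working day
POINTS_PER_DAY = 1.0  # assumption: replace with your team's observed rate


@dataclass
class Member:  # hypothetical shape for one person's availability
    name: str
    pto_days: float = 0
    meeting_hours: float = 0


def available_days(member: Member, sprint_days: int) -> float:
    """Working days left after PTO and meetings, never below zero."""
    meeting_days = member.meeting_hours / HOURS_PER_DAY
    return max(sprint_days - member.pto_days - meeting_days, 0.0)


def team_capacity(team: list, sprint_days: int) -> float:
    """Sum everyone's available days and convert the total to points."""
    return sum(available_days(m, sprint_days) for m in team) * POINTS_PER_DAY


# Hypothetical two-person team in a 10-day sprint
team = [
    Member("Dev A", pto_days=2, meeting_hours=8),  # 10 - 2 - 1 = 7 days
    Member("Dev B", meeting_hours=12),             # 10 - 1.5 = 8.5 days
]
print(team_capacity(team, sprint_days=10))  # 15.5
```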

## Output

```markdown
## Sprint Plan: [Sprint Name]
**Dates:** [Start] — [End] | **Team:** [X] engineers
**Sprint Goal:** [One clear sentence about what success looks like]

### Capacity
| Person | Available Days | Allocation | Notes |
|--------|---------------|------------|-------|
| [Name] | [X] of [Y] | [X] points/hours | [PTO, on-call, etc.] |
| **Total** | **[X]** | **[X] points** | |

### Sprint Backlog
| Priority | Item | Estimate | Owner | Dependencies |
|----------|------|----------|-------|--------------|
| P0 | [Must ship] | [X] pts | [Person] | [None / Blocked by X] |
| P1 | [Should ship] | [X] pts | [Person] | [None] |
| P2 | [Stretch] | [X] pts | [Person] | [None] |

### Planned Capacity: [X] points | Sprint Load: [X] points ([X]% of capacity)

### Risks
| Risk | Impact | Mitigation |
|------|--------|------------|
| [Risk] | [What happens] | [What to do] |

### Definition of Done
- [ ] Code reviewed and merged
- [ ] Tests passing
- [ ] Documentation updated (if applicable)
- [ ] Product sign-off

### Key Dates
| Date | Event |
|------|-------|
| [Date] | Sprint start |
| [Date] | Mid-sprint check-in |
| [Date] | Sprint end / Demo |
| [Date] | Retro |
```
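
The percentage in the "Planned Capacity" line is sprint load divided by capacity. One way to fill that line in is sketched here, assuming P2 stretch items don't count toward load (the template doesn't say either way). The `load_summary` helper and the sample backlog are hypothetical.

```python
def load_summary(capacity: int, backlog: list) -> str:
    """Build the template's capacity line from (priority, points) pairs."""
    if capacity <= 0:
        raise ValueError("capacity must be positive")
    # Assumption: P2 (stretch) items are excluded from the sprint load
    load = sum(points for priority, points in backlog if priority != "P2")
    percent = round(100 * load / capacity)
    return (
        f"### Planned Capacity: {capacity} points | "
        f"Sprint Load: {load} points ({percent}% of capacity)"
    )


# Hypothetical backlog: 30 points of P0/P1 work plus 5 points of stretch
backlog = [("P0", 13), ("P0", 8), ("P1", 5), ("P1", 3), ("P1", 1), ("P2", 5)]
print(load_summary(40, backlog))
# ### Planned Capacity: 40 points | Sprint Load: 30 points (75% of capacity)
```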

## Tips

1. **Leave buffer**: Plan to 70-80% of capacity. Unplanned work will interrupt the sprint.
2. **One clear sprint goal**: If you can't state it in one sentence, the sprint is unfocused.
3. **Identify stretch items**: Decide up front what to cut if work takes longer than expected.
4. **Carry over honestly**: If something didn't ship, understand why before recommitting to it.
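
Tips 1 and 3 can be combined into a simple scoping pass. This is a rough sketch, assuming a 75% target (the midpoint of the 70-80% range), a fill in priority order that stops at the first item that doesn't fit, and P2 items that always stay uncommitted. The `scope_sprint` function and the backlog items are hypothetical.

```python
def scope_sprint(items: list, capacity: float, target: float = 0.75):
    """Split (name, priority, points) items into committed and deferred names."""
    budget = capacity * target  # assumption: 75% target leaves a 25% buffer
    committed, deferred = [], []
    used, full = 0, False
    # "P0" < "P1" < "P2" as strings; the stable sort keeps backlog order within a tier
    for name, priority, points in sorted(items, key=lambda item: item[1]):
        if used + points > budget:
            full = True  # stop committing once one item overflows the budget
        if full or priority == "P2":  # assumption: stretch work is never committed
            deferred.append(name)
        else:
            committed.append(name)
            used += points
    return committed, deferred


# Hypothetical backlog; 20 points of capacity gives a 15-point budget
items = [
    ("Export", "P2", 3),
    ("Login fix", "P0", 5),
    ("Billing (carryover)", "P1", 5),
    ("Audit log", "P0", 3),
    ("Search", "P1", 8),
]
committed, deferred = scope_sprint(items, capacity=20)
print(committed)  # ['Login fix', 'Audit log', 'Billing (carryover)']
print(deferred)   # ['Search', 'Export']
```

Stopping at the first overflow keeps a small, lower-priority item from jumping ahead of a larger, more important one. The carryover item gets no special treatment here: it competes on priority like everything else.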
