---
name: stakeholder-update
description: Generate a stakeholder update tailored to audience and cadence. Use when writing a weekly or monthly status for leadership, announcing a launch, escalating a risk or blocker, or translating the same progress into exec-brief, engineering-detail, or customer-facing versions.
argument-hint: "<update type and audience>"
---

# Stakeholder Update

> If you see unfamiliar placeholders or need to check which tools are connected, see [CONNECTORS.md](../../CONNECTORS.md).

Generate a stakeholder update tailored to the audience and cadence.

## Usage

```
/stakeholder-update $ARGUMENTS
```

## Workflow

### 1. Determine Update Type

Ask the user what kind of update they need:
- **Weekly**: Regular cadence update on progress, blockers, and next steps
- **Monthly**: Higher-level summary with trends, milestones, and strategic alignment
- **Launch**: Announcement of a feature or product launch with details and impact
- **Ad-hoc**: One-off update for a specific situation (escalation, pivot, major decision)

### 2. Determine Audience

Ask who the update is for:
- **Executives / leadership**: High-level, outcome-focused, strategic framing, brief
- **Engineering team**: Technical detail, implementation context, blockers, decisions needed
- **Cross-functional partners**: Context-appropriate detail, focus on shared goals and dependencies
- **Customers / external**: Benefits-focused, clear timelines, no internal jargon
- **Board**: Metrics-driven, strategic, risk-focused, very concise

### 3. Pull Context from Connected Tools

If **~~project tracker** is connected:
- Pull status of roadmap items and milestones
- Identify completed items since last update
- Surface items that are at risk or blocked
- Pull sprint or iteration progress

If **~~chat** is connected:
- Search for relevant team discussions and decisions
- Find blockers or issues raised in channels
- Identify key decisions made asynchronously

If **~~meeting transcription** is connected:
- Pull recent meeting notes and discussion summaries
- Find decisions and action items from relevant meetings

If **~~knowledge base** is connected:
- Search for recent meeting notes
- Find decision documents or design reviews

If no tools are connected, ask the user to provide:
- What was accomplished since the last update
- Current blockers or risks
- Key decisions made or needed
- What is coming next

### 4. Generate the Update

Structure the update for the target audience using the templates and frameworks below.

**For executives**: TL;DR, status color (G/Y/R), key progress tied to goals, decisions made, risks with mitigation, specific asks, and next milestones. Keep it under 300 words.

**For engineering**: What shipped (with links), what is in progress (with owners), blockers, decisions needed (with options and recommendation), and what is coming next.

**For cross-functional partners**: What is coming that affects them, what you need from them (with deadlines), decisions that impact their team, and areas open for input.

**For customers**: What is new (framed as benefits), what is coming soon, known issues with workarounds, and how to provide feedback. No internal jargon.

**For launch announcements**: What launched, why it matters, key details (scope, availability, limitations), success metrics, rollout plan, and feedback channels.

### 5. Review and Deliver

After generating the update:
- Ask if the user wants to adjust tone, detail level, or emphasis
- Offer to format for the delivery channel (email, chat post, doc, slides)
- If **~~chat** is connected, offer to draft the message for sending

## Update Templates by Audience

### Executive / Leadership Update
Executives want: strategic context, progress against goals, risks that need their help, decisions that need their input.

**Format**:
```
Status: [Green / Yellow / Red]

TL;DR: [One sentence — the most important thing to know]

Progress:
- [Outcome achieved, tied to goal/OKR]
- [Milestone reached, with impact]
- [Key metric movement]

Risks:
- [Risk]: [Mitigation plan]. [Ask if needed].

Decisions needed:
- [Decision]: [Options with recommendation]. Need by [date].

Next milestones:
- [Milestone] — [Date]
```

**Tips for executive updates**:
- Lead with the conclusion, not the journey. Executives want "we shipped X and it moved Y metric" not "we had 14 standups and resolved 23 tickets."
- Keep it under 200 words. If they want more, they will ask.
- Status color should reflect YOUR genuine assessment, not what you think they want to hear. Yellow is not a failure — it is good risk management.
- Only include risks you want help with. Do not list risks you are already handling unless they need to know.
- Asks must be specific: "Decision on X by Friday," not "support needed."
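
If you generate these updates from structured data, the executive format can be sketched as a small renderer that also checks length. This is a minimal sketch: `ExecUpdate`, `render_exec_update`, and the sample content are hypothetical. The default cap follows the 300-word limit in the Output Format section, and omitting empty sections is an assumption.

```python
from dataclasses import dataclass, field


@dataclass
class ExecUpdate:
    """Hypothetical container mirroring the executive template."""
    status: str  # "Green", "Yellow", or "Red"
    tldr: str
    progress: list[str] = field(default_factory=list)
    risks: list[str] = field(default_factory=list)
    decisions: list[str] = field(default_factory=list)
    milestones: list[str] = field(default_factory=list)


def render_exec_update(update: ExecUpdate, max_words: int = 300) -> str:
    """Hypothetical helper: render the update, rejecting it if it runs too long."""
    if update.status not in {"Green", "Yellow", "Red"}:
        raise ValueError(f"Unknown status: {update.status}")

    # Status and TL;DR always come first so the conclusion leads.
    parts = [f"Status: {update.status}", f"TL;DR: {update.tldr}"]
    sections = [
        ("Progress", update.progress),
        ("Risks", update.risks),
        ("Decisions needed", update.decisions),
        ("Next milestones", update.milestones),
    ]
    for title, items in sections:
        if items:  # Assumption: empty sections are left out entirely.
            parts.append("\n".join([f"{title}:"] + [f"- {item}" for item in items]))

    text = "\n\n".join(parts)
    # Rough whitespace-based count; labels and bullet markers are included.
    word_count = len(text.split())
    if word_count > max_words:
        raise ValueError(f"Update is {word_count} words; limit is {max_words}")
    return text


# Hypothetical sample content.
print(render_exec_update(ExecUpdate(
    status="Yellow",
    tldr="Launch is at risk pending a vendor decision.",
    decisions=["Vendor choice: A or B, recommend A. Need by Friday."],
)))
```

Raising an error instead of truncating leaves the choice of what to cut with the author.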

### Engineering Team Update
Engineers want: clear priorities, technical context, blockers resolved, decisions that affect their work.

**Format**:
```
Shipped:
- [Feature/fix] — [Link to PR/ticket]. [Impact if notable].

In progress:
- [Item] — [Owner]. [Expected completion]. [Blockers if any].

Decisions:
- [Decision made]: [Rationale]. [Link to ADR if exists].
- [Decision needed]: [Context]. [Options]. [Recommendation].

Priority changes:
- [What changed and why]

Coming up:
- [Next items] — [Context on why these are next]
```

**Tips for engineering updates**:
- Link to specific tickets, PRs, and documents. Engineers want to click through for details.
- When priorities change, explain why. Engineers are more bought in when they understand the reason.
- Be explicit about what is blocking them and what you are doing to unblock it.
- Do not waste their time with information that does not affect their work.

### Cross-Functional Partner Update
Partners (design, marketing, sales, support) want: what is coming that affects them, what they need to prepare for, how to give input.

**Format**:
```
What's coming:
- [Feature/launch] — [Date]. [What this means for your team].

What we need from you:
- [Specific ask] — [Context]. By [date].

Decisions made:
- [Decision] — [How it affects your team].

Open for input:
- [Topic we'd love feedback on] — [How to provide it].
```

### Customer / External Update
Customers want: what is new, what is coming, how it benefits them, how to get started.

**Format**:
```
What's new:
- [Feature] — [Benefit in customer terms]. [How to use it / link].

Coming soon:
- [Feature] — [Expected timing]. [Why it matters to you].

Known issues:
- [Issue] — [Status]. [Workaround if available].

Feedback:
- [How to share feedback or request features]
```

**Tips for customer updates**:
- No internal jargon. No ticket numbers. No technical implementation details.
- Frame everything in terms of what the customer can now DO, not what you built.
- Be honest about timelines but do not overcommit. "Later this quarter" is better than a date you might miss.
- Only mention known issues if they are customer-impacting and you have a resolution plan.

## Status Reporting Framework

### Green / Yellow / Red Status

**Green** (On Track):
- Progressing as planned
- No significant risks or blockers
- On track to meet commitments and deadlines
- Use Green when things are genuinely going well — not as a default

**Yellow** (At Risk):
- Progress is slower than planned, or a risk has materialized
- Mitigation is underway but outcome is uncertain
- May miss commitments without intervention or scope adjustment
- Use Yellow proactively — the earlier you flag risk, the more options you have

**Red** (Off Track):
- Significantly behind plan
- Major blocker or risk without clear mitigation
- Will miss commitments without significant intervention (scope cut, resource addition, timeline extension)
- Use Red when you genuinely need help. Do not wait until it is too late.

### When to Change Status
- Move to Yellow at the FIRST sign of risk, not when you are sure things are bad
- Move to Red when you have exhausted your own options and need escalation
- Move back to Green only when the risk is genuinely resolved, not just paused
- Document what changed when you change status — "Moved to Yellow because [reason]"
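
These rules can be sketched as a simple decision function. The names `suggest_status` and `describe_change` and their parameters are hypothetical, and reducing a project to two inputs is a deliberate simplification. The sketch assumes a paused risk still counts as open.

```python
from enum import Enum
from typing import Optional


class Status(Enum):
    GREEN = "Green"
    YELLOW = "Yellow"
    RED = "Red"


def suggest_status(open_risks: int, options_exhausted: bool) -> Status:
    """Hypothetical helper. Assumption: paused risks are counted in open_risks."""
    if open_risks == 0:
        return Status.GREEN  # Green only when every risk is resolved.
    if options_exhausted:
        return Status.RED  # Own options are used up, so escalate.
    return Status.YELLOW  # Any open risk is enough to leave Green.


def describe_change(old: Status, new: Status, reason: str) -> Optional[str]:
    """Hypothetical helper: return a change note, or None if nothing changed."""
    if old is new:
        return None
    if not reason.strip():
        raise ValueError("A status change needs a documented reason")
    return f"Moved to {new.value} because {reason}"


new_status = suggest_status(open_risks=1, options_exhausted=False)
print(describe_change(Status.GREEN, new_status, "the vendor contract is unsigned"))
# Moved to Yellow because the vendor contract is unsigned
```

Treat the result as a prompt for judgment. The reported color should still be your own assessment.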

## Risk Communication

### ROAM Framework for Risk Management
- **Resolved**: Risk is no longer a concern. Document how it was resolved.
- **Owned**: Risk is acknowledged and someone is actively managing it. State the owner and the mitigation plan.
- **Accepted**: Risk is known but we are choosing to proceed without mitigation. Document the rationale.
- **Mitigated**: Actions have reduced the risk to an acceptable level. Document what was done.
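
Each ROAM category implies something that must be written down, which makes a risk log easy to check. A minimal sketch, assuming risks are stored as plain dictionaries; the field names, `missing_fields`, and the sample risk are hypothetical.

```python
# Hypothetical field names for what each ROAM category asks you to document.
REQUIRED_FIELDS = {
    "Resolved": ["resolution"],
    "Owned": ["owner", "mitigation_plan"],
    "Accepted": ["rationale"],
    "Mitigated": ["actions_taken"],
}


def missing_fields(risk: dict[str, str]) -> list[str]:
    """Return the required fields that are absent or blank for this risk."""
    required = REQUIRED_FIELDS[risk["roam"]]
    return [name for name in required if not risk.get(name, "").strip()]


# Hypothetical risk: it has an owner but no mitigation plan yet.
risk = {"title": "Vendor API may slip", "roam": "Owned", "owner": "Payments team"}
print(missing_fields(risk))  # ['mitigation_plan']
```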

### Communicating Risks Effectively
1. **State the risk clearly**: "There is a risk that [thing] happens because [reason]"
2. **Quantify the impact**: "If this happens, the consequence is [impact]"
3. **State the likelihood**: "This is [likely/possible/unlikely] because [evidence]"
4. **Present the mitigation**: "We are managing this by [actions]"
5. **Make the ask**: "We need [specific help] to further reduce this risk"
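
The five steps above can be sketched as a fill-in structure that refuses to render while any part is blank. `RiskStatement`, its field names, and the sample values are hypothetical, and the sketch assumes `event` is written as a full clause.

```python
from dataclasses import dataclass, fields

LIKELIHOODS = ("likely", "possible", "unlikely")


@dataclass
class RiskStatement:
    """Hypothetical record holding the inputs for the five sentences."""
    event: str  # Assumption: a full clause, e.g. "the launch slips"
    reason: str
    impact: str
    likelihood: str
    evidence: str
    actions: str
    ask: str

    def render(self) -> str:
        blank = [f.name for f in fields(self) if not getattr(self, f.name).strip()]
        if blank:
            raise ValueError(f"Missing parts: {blank}")
        if self.likelihood not in LIKELIHOODS:
            raise ValueError(f"likelihood must be one of {LIKELIHOODS}")
        # One sentence per step: risk, impact, likelihood, mitigation, ask.
        return " ".join([
            f"There is a risk that {self.event} because {self.reason}.",
            f"If this happens, the consequence is {self.impact}.",
            f"This is {self.likelihood} because {self.evidence}.",
            f"We are managing this by {self.actions}.",
            f"We need {self.ask} to further reduce this risk.",
        ])


# Hypothetical sample values.
print(RiskStatement(
    event="the launch slips",
    reason="security review has not started",
    impact="a two-week delay",
    likelihood="possible",
    evidence="the review queue is full",
    actions="submitting the design doc early",
    ask="a named reviewer by Friday",
).render())
```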

### Common Mistakes in Risk Communication
- Burying risks in good news. Lead with risks when they are important.
- Being vague: "There might be some delays" — specify what, how long, and why.
- Presenting risks without mitigations. Every risk should come with a plan.
- Waiting too long. A risk communicated early is a planning input. A risk communicated late is a fire drill.

## Decision Documentation (ADRs)

### Architecture Decision Record Format
Document important decisions for future reference:

```
# [Decision Title]

## Status
[Proposed / Accepted / Deprecated / Superseded by ADR-XXX]

## Context
What is the situation that requires a decision? What forces are at play?

## Decision
What did we decide? State the decision clearly and directly.

## Consequences
What are the implications of this decision?
- Positive consequences
- Negative consequences or tradeoffs accepted
- What this enables or prevents in the future

## Alternatives Considered
What other options were evaluated?
For each: what was it, why was it rejected?
```

### When to Write an ADR
- Strategic product decisions (which market segment to target, which platform to support)
- Significant technical decisions (architecture choices, vendor selection, build vs buy)
- Controversial decisions where people disagreed (document the rationale for future reference)
- Decisions that constrain future options (choosing a technology, signing a partnership)
- Decisions you expect people to question later (capture the context while it is fresh)

### Tips for Decision Documentation
- Write ADRs close to when the decision is made, not weeks later
- Include who was involved in the decision and who made the final call
- Document the context generously — future readers will not have today's context
- It is okay to document decisions that were wrong in hindsight — add a "superseded by" link
- Keep them short. One page is better than five.

## Meeting Facilitation

### Stand-up / Daily Sync
**Purpose**: Surface blockers, coordinate work, maintain momentum.
**Format**: Each person shares:
- What they accomplished since last sync
- What they are working on next
- What is blocking them

**Facilitation tips**:
- Keep it to 15 minutes. If discussions emerge, take them offline.
- Focus on blockers — this is the highest-value part of standup
- Track blockers and follow up on resolution
- Cancel standup if there is nothing to sync on. Respect people's time.

### Sprint / Iteration Planning
**Purpose**: Commit to work for the next sprint. Align on priorities and scope.
**Format**:
1. Review: what shipped last sprint, what carried over, what was cut
2. Priorities: what are the most important things to accomplish this sprint
3. Capacity: how much can the team take on (account for PTO, on-call, meetings)
4. Commitment: select items from the backlog that fit capacity and priorities
5. Dependencies: flag any cross-team or external dependencies
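
The capacity and commitment steps come down to simple arithmetic, sketched here under stated assumptions: estimates are in person-days, meetings take a flat 25% of the remaining time, and selection stops at the first item that does not fit. The function names, team data, and backlog items are hypothetical.

```python
def sprint_capacity(sprint_days: int, days_away: list[tuple[int, int]],
                    meeting_share: float = 0.25) -> float:
    """Hypothetical helper. days_away holds (pto_days, on_call_days) per person."""
    available = sum(max(sprint_days - pto - on_call, 0) for pto, on_call in days_away)
    # Assumption: meetings consume a flat share of the remaining days.
    return available * (1 - meeting_share)


def commit(backlog: list[tuple[str, float]], capacity: float) -> list[str]:
    """Hypothetical helper: take items in priority order until one does not fit."""
    committed, used = [], 0.0
    for name, estimate in backlog:
        if used + estimate > capacity:
            break  # Stop here so lower-priority work does not jump the queue.
        committed.append(name)
        used += estimate
    return committed


# Hypothetical team of three: one fully available, one with PTO, one on call.
capacity = sprint_capacity(10, [(0, 0), (2, 0), (0, 5)])
backlog = [("SSO login", 8), ("Export fix", 5), ("Audit log", 6), ("Copy edits", 2)]
print(capacity)                   # 17.25
print(commit(backlog, capacity))  # ['SSO login', 'Export fix']
```

Stopping at the first item that does not fit leaves slack, which favors committing to less and delivering reliably.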

**Facilitation tips**:
- Come with a proposed priority order. Do not ask the team to prioritize from scratch.
- Push back on overcommitment. It is better to commit to less and deliver reliably.
- Ensure every item has a clear owner and clear acceptance criteria.
- Flag items that are underscoped or have hidden complexity.

### Retrospective
**Purpose**: Reflect on what went well, what did not, and what to change.
**Format**:
1. Set the stage: remind the team of the goal and create psychological safety
2. Gather data: what went well, what did not go well, what was confusing
3. Generate insights: identify patterns and root causes
4. Decide actions: pick 1-3 specific improvements to try next sprint
5. Close: thank people for honest feedback

**Facilitation tips**:
- Create psychological safety. People must feel safe to be honest.
- Focus on systems and processes, not individuals.
- Limit to 1-3 action items. More than that and nothing changes.
- Follow up on previous retro action items. If you never follow up, people stop engaging.
- Vary the retro format occasionally to prevent staleness.

### Stakeholder Review / Demo
**Purpose**: Show progress, gather feedback, build alignment.
**Format**:
1. Context: remind stakeholders of the goal and what they saw last time
2. Demo: show what was built. Use the real product, not slides.
3. Metrics: share any early data or feedback
4. Feedback: structured time for questions and input
5. Next steps: what is coming next and when the next review will be

**Facilitation tips**:
- Demo the real product whenever possible. Slides are not demos.
- Frame feedback collection: "What feedback do you have on X?" is better than "Any thoughts?"
- Capture feedback visibly and commit to addressing it (or explaining why not)
- Set expectations about what kind of feedback is actionable at this stage

## Output Format

Keep updates scannable. Use bold for key points, bullets for lists. Executive updates should be under 300 words. Engineering updates can be longer but should still be structured for skimming.

## Tips

- The most common mistake in stakeholder updates is burying the lead. Start with the most important thing.
- Status colors (Green/Yellow/Red) should reflect reality, not optimism. Yellow is not a failure — it is good risk communication.
- Asks should be specific and actionable. "We need help" is not an ask. "We need a decision on X by Friday" is.
- For executives, frame everything in terms of outcomes and goals, not activities and tasks.
- If there is bad news, lead with it. Do not hide it after good news.
- Match the length to the audience's attention. Executives get a few bullets. Engineering gets the details they need.
