---
name: synthesize-research
description: Synthesize user research from interviews, surveys, and feedback into structured insights. Use when you have a pile of interview notes, survey responses, or support tickets to make sense of, need to extract themes and rank findings by frequency and impact, or want to turn raw feedback into roadmap recommendations.
argument-hint: "<research topic or question>"
---

# Synthesize Research

> If you see unfamiliar placeholders or need to check which tools are connected, see [CONNECTORS.md](../../CONNECTORS.md).

Synthesize user research from multiple sources into structured insights and recommendations.

## Usage

```
/synthesize-research $ARGUMENTS
```

## Workflow

### 1. Gather Research Inputs

Accept research from any combination of:
- **Pasted text**: Interview notes, transcripts, survey responses, feedback
- **Uploaded files**: Research documents, spreadsheets, recording summaries
- **~~knowledge base** (if connected): Search for research documents, interview notes, survey results
- **~~user feedback** (if connected): Pull recent support tickets, feature requests, bug reports
- **~~product analytics** (if connected): Pull usage data, funnel metrics, behavioral data
- **~~meeting transcription** (if connected): Pull interview recordings, meeting summaries, and discussion notes

Ask the user what they have:
- What type of research? (interviews, surveys, usability tests, analytics, support tickets, sales call notes)
- How many sources / participants?
- Is there a specific question or hypothesis they are investigating?
- What decisions will this research inform?

### 2. Process the Research

For each source, extract:
- **Key observations**: What did users say, do, or experience?
- **Quotes**: Verbatim quotes that illustrate important points
- **Behaviors**: What users actually did (vs what they said they do)
- **Pain points**: Frustrations, workarounds, and unmet needs
- **Positive signals**: What works well, moments of delight
- **Context**: User segment, use case, experience level
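
One way to keep these extractions consistent across sources is to store each item as a small record. This is a minimal sketch: the `Observation` class, its field names, the `KINDS` labels, and the sample entries are all hypothetical.

```python
from dataclasses import dataclass

# Hypothetical labels mirroring the extraction categories.
KINDS = {"observation", "quote", "behavior", "pain_point", "positive_signal"}


@dataclass(frozen=True)
class Observation:
    """Hypothetical record for one item extracted from one source."""

    source_id: str  # anonymized participant or ticket ID, never a name
    segment: str    # context: user segment
    kind: str       # must be one of KINDS
    text: str       # verbatim for quotes, paraphrased otherwise

    def __post_init__(self):
        # Reject labels outside the agreed set so later counts stay comparable.
        if self.kind not in KINDS:
            raise ValueError(f"unknown kind: {self.kind}")


# Placeholder entries, not real research data.
notes = [
    Observation("P1", "enterprise admin", "behavior", "Exports to a spreadsheet weekly"),
    Observation("P1", "enterprise admin", "pain_point", "Cannot schedule the export"),
]

pain_points = [n.text for n in notes if n.kind == "pain_point"]
print(pain_points)  # ['Cannot schedule the export']
```

Keeping `source_id` and `segment` on every record makes source attribution and per-segment counts straightforward later.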

### 3. Identify Themes and Patterns

Apply thematic analysis. See **Research Synthesis Methodology** below for guidance on it, along with affinity mapping and triangulation.

Group observations into themes, count frequency across participants, and assess impact severity. Note contradictions and surprises.

Create a priority matrix:
- **High frequency + High impact**: Top priority findings
- **Low frequency + High impact**: Important for specific segments
- **High frequency + Low impact**: Quality-of-life improvements
- **Low frequency + Low impact**: Note but deprioritize
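
The matrix can be sketched as a lookup on two cutoffs. The 1-5 impact scale, the 50% frequency cutoff, the impact cutoff of 4, and the `classify` helper are assumptions to adjust per study.

```python
# (high frequency, high impact) -> quadrant of the priority matrix
QUADRANTS = {
    (True, True): "Top priority findings",
    (False, True): "Important for specific segments",
    (True, False): "Quality-of-life improvements",
    (False, False): "Note but deprioritize",
}


def classify(mentions, participants, impact, freq_cutoff=0.5, impact_cutoff=4):
    """Hypothetical helper. Both cutoffs and the 1-5 impact scale are assumed."""
    # mentions counts distinct participants who raised the theme.
    high_frequency = mentions / participants >= freq_cutoff
    high_impact = impact >= impact_cutoff
    return QUADRANTS[(high_frequency, high_impact)]


print(classify(mentions=7, participants=10, impact=4))  # Top priority findings
print(classify(mentions=2, participants=10, impact=5))  # Important for specific segments
```

Using a share of participants instead of a raw count keeps the cutoff meaningful when study sizes differ.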

### 4. Generate the Synthesis

Produce a structured research synthesis:

#### Research Overview
- Methodology: what types of research, how many participants/sources
- Research question(s): what we set out to learn
- Timeframe: when the research was conducted

#### Key Findings
For each major finding (aim for 5-8):
- **Finding statement**: One clear sentence describing the insight
- **Evidence**: Supporting quotes, data points, or observations (with source attribution)
- **Frequency**: How many participants/sources support this finding
- **Impact**: How significantly this affects the user experience or business
- **Confidence level**: High (strong evidence), Medium (suggestive), Low (early signal)

Order findings by priority (frequency x impact).
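
A minimal sketch of that ordering, assuming frequency is a participant count and impact is rated 1-5. The finding names and numbers are placeholders.

```python
# Placeholder findings. The 1-5 impact scale is an assumption.
findings = [
    {"name": "A", "frequency": 8, "impact": 2, "confidence": "High"},
    {"name": "B", "frequency": 3, "impact": 5, "confidence": "Low"},
    {"name": "C", "frequency": 6, "impact": 3, "confidence": "Medium"},
]

# Highest frequency x impact first; confidence is reported but not multiplied in.
ranked = sorted(findings, key=lambda f: f["frequency"] * f["impact"], reverse=True)

for f in ranked:
    print(f["name"], f["frequency"] * f["impact"], f["confidence"])
# C 18 Medium
# A 16 High
# B 15 Low
```

Scores this close are effectively ties, so the confidence level is a reasonable guide to the final order.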

#### User Segments / Personas
If the research reveals distinct user segments:
- Segment name and description
- Key characteristics and behaviors
- Unique needs and pain points
- Size estimate if data is available

#### Opportunity Areas
Based on the findings, identify opportunity areas:
- Which user needs are unmet or underserved
- Where current solutions fall short
- Which new capabilities would unlock value
- Prioritized by potential impact

#### Recommendations
Specific, actionable recommendations:
- What to build, change, or investigate further
- Tied back to specific findings
- Prioritized by impact and feasibility

#### Open Questions
What the research did not answer:
- Gaps in understanding
- Areas needing further investigation
- Suggested follow-up research methods

### 5. Review and Extend

After generating the synthesis:
- Ask if any findings need more detail or different framing
- Offer to generate specific artifacts: persona documents, opportunity maps, research presentations
- Offer to create follow-up research plans for open questions
- Offer to draft product implications (how findings should influence the roadmap)

## Research Synthesis Methodology

### Thematic Analysis
The core method for synthesizing qualitative research:

1. **Familiarization**: Read through all the data. Get a feel for the overall landscape before coding anything.
2. **Initial coding**: Go through the data systematically. Tag each observation, quote, or data point with descriptive codes. Be generous with codes, since merging them later is easier than splitting them.
3. **Theme development**: Group related codes into candidate themes. A theme captures something important about the data in relation to the research question.
4. **Theme review**: Check themes against the data. Does each theme have sufficient evidence? Are themes distinct from each other? Do they tell a coherent story?
5. **Theme refinement**: Define and name each theme clearly. Write a 1-2 sentence description of what each theme captures.
6. **Report**: Write up the themes as findings with supporting evidence.
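
The coding and naming are judgment calls, but the bookkeeping behind steps 2 through 4 can be sketched as follows. The codes, theme names, and participant IDs are hypothetical.

```python
from collections import defaultdict

# Step 2 output (placeholder data): (participant, code) pairs.
coded = [
    ("P1", "csv-export-workaround"),
    ("P1", "manual-copy-paste"),
    ("P2", "manual-copy-paste"),
    ("P3", "lost-in-setup"),
    ("P3", "likes-dark-mode"),
]

# Step 3 output (hypothetical): the analyst's mapping from code to candidate theme.
theme_of = {
    "csv-export-workaround": "Getting data out is manual",
    "manual-copy-paste": "Getting data out is manual",
    "lost-in-setup": "Setup is confusing",
}

# Step 4 check: how many distinct participants support each theme?
supporters = defaultdict(set)
unassigned = []
for participant, code in coded:
    if code in theme_of:
        supporters[theme_of[code]].add(participant)
    else:
        unassigned.append(code)  # codes that fit no theme yet

support = {theme: len(people) for theme, people in supporters.items()}
print(support)     # {'Getting data out is manual': 2, 'Setup is confusing': 1}
print(unassigned)  # ['likes-dark-mode']
```

Counting distinct participants stops one talkative interviewee from inflating a theme: the first theme has three coded items but only two supporters.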

### Affinity Mapping
A collaborative method for grouping observations:

1. **Capture observations**: Write each distinct observation, quote, or data point as a separate note
2. **Cluster**: Group similar notes together. Do not pre-define categories; let them emerge from the data.
3. **Label clusters**: Give each cluster a descriptive name that captures the common thread
4. **Organize clusters**: Arrange clusters into higher-level groups if patterns emerge
5. **Identify themes**: The clusters and their relationships reveal the key themes

**Tips for affinity mapping**:
- One observation per note. Do not combine multiple insights.
- Move notes between clusters freely. The first grouping is rarely the best.
- If a cluster gets too large, it probably contains multiple themes. Split it.
- Outliers can point to an edge case or an overlooked segment. Do not force every observation into a cluster.
- The process of grouping is as valuable as the output. It builds shared understanding.

### Triangulation
Strengthen findings by combining multiple data sources:

- **Methodological triangulation**: Same question, different methods (interviews + survey + analytics)
- **Source triangulation**: Same method, different participants or segments
- **Temporal triangulation**: Same observation at different points in time

A finding supported by multiple sources and methods is much stronger than one supported by a single source. When sources disagree, investigate why: the disagreement may reveal different user segments or contexts.
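
A rough way to check which kinds of triangulation a finding has, assuming each supporting piece of evidence is tagged with its method, segment, and period. The `triangulation` helper and the sample evidence are hypothetical.

```python
from collections import defaultdict


def triangulation(evidence):
    """Hypothetical check over (method, segment, period) tuples for one finding."""
    segments_by_method = defaultdict(set)
    periods = set()
    for method, segment, period in evidence:
        segments_by_method[method].add(segment)
        periods.add(period)
    return {
        # More than one method supports the finding.
        "methodological": len(segments_by_method) > 1,
        # At least one method found it in more than one segment.
        "source": any(len(s) > 1 for s in segments_by_method.values()),
        # It was observed in more than one period.
        "temporal": len(periods) > 1,
    }


# Placeholder evidence for a single finding.
evidence = [
    ("interview", "enterprise", "Q1"),
    ("interview", "smb", "Q1"),
    ("survey", "smb", "Q1"),
]
print(triangulation(evidence))
# {'methodological': True, 'source': True, 'temporal': False}
```

A `False` entry suggests a follow-up; here, checking whether the finding still holds in a later period.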

## Interview Note Analysis

### Extracting Insights from Interview Notes
For each interview, identify:

**Observations**: What did the participant describe doing, experiencing, or feeling?
- Distinguish between behaviors (what they do) and attitudes (what they think/feel)
- Note context: when, where, with whom, how often
- Flag workarounds: each one points to an unmet need

**Direct quotes**: Verbatim statements that powerfully illustrate a point
- Good quotes are specific and vivid, not generic
- Attribute to participant type, not name: "Enterprise admin, 200-person team" not "Sarah"
- A quote is evidence, not a finding. The finding is your interpretation of what the quote means.

**Behaviors vs stated preferences**: What people DO often differs from what they SAY they want
- Behavioral observations are stronger evidence than stated preferences
- If a participant says "I want feature X" but their workflow shows they never use similar features, note the contradiction
- Look for revealed preferences through actual behavior
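
When usage data is available, this contradiction check can be sketched by comparing each stated request with activity in the closest existing feature area. The mapping of requests to areas and all of the counts are hypothetical.

```python
# Placeholder data: the existing feature area closest to what each participant asked for.
requested_area = {"P1": "reporting", "P2": "automation"}

# Placeholder data: recent usage events per (participant, feature area).
usage = {("P1", "reporting"): 14, ("P2", "reporting"): 3}

# Flag requests with no recorded activity in the related area.
contradictions = [
    (participant, area)
    for participant, area in requested_area.items()
    if usage.get((participant, area), 0) == 0
]
print(contradictions)  # [('P2', 'automation')]
```

A flag is a prompt for a follow-up question, since zero usage can also mean the existing feature is hard to find or does not fit the workflow.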

**Signals of intensity**: How much does this matter to the participant?
- Emotional language: frustration, excitement, resignation
- Frequency: how often they encounter the issue
- Workarounds: how much effort they spend working around the problem
- Impact: what the consequence is when things go wrong

### Cross-Interview Analysis
After processing individual interviews:
- Look for patterns: which observations appear across multiple participants?
- Note frequency: how many participants mentioned each theme?
- Identify segments: do different types of users have different patterns?
- Surface contradictions: where do participants disagree? This often reveals meaningful segments.
- Find surprises: what challenged your prior assumptions?
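
The frequency and segment checks amount to a theme-by-segment table. A minimal sketch, with hypothetical participants, segments, and themes:

```python
from collections import Counter

# Placeholder data: participant -> segment, and theme -> participants who raised it.
segment_of = {"P1": "enterprise", "P2": "enterprise", "P3": "smb", "P4": "smb", "P5": "smb"}
raised_by = {"permissions": {"P1", "P2"}, "onboarding": {"P2", "P3", "P4"}}

segment_sizes = Counter(segment_of.values())

table = {}
for theme, people in raised_by.items():
    hits = Counter(segment_of[p] for p in people)
    # Report "mentions/segment size" so small denominators stay visible.
    table[theme] = {seg: f"{hits[seg]}/{size}" for seg, size in segment_sizes.items()}

print(table["permissions"])  # {'enterprise': '2/2', 'smb': '0/3'}
print(table["onboarding"])   # {'enterprise': '1/2', 'smb': '2/3'}
```

Overall, `permissions` looks like a minority theme (2 of 5), but the breakdown shows every enterprise participant raised it.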

## Survey Data Interpretation

### Quantitative Survey Analysis
- **Response rate**: What share of invited users responded, and do they represent the target population? Low response rates raise the risk of non-response bias.
- **Distribution**: Look at the shape of responses, not just averages. On a 1-5 scale, a bimodal distribution (lots of 1s and 5s) tells a different story than a bell-shaped one (lots of 3s), even when the averages match.
- **Segmentation**: Break down responses by user segment. Aggregates can mask important differences.
- **Statistical significance**: Small samples carry wide margins of error. Do not draw conclusions from differences that fall within that margin.
- **Benchmark comparison**: How do scores compare to industry benchmarks or previous surveys?
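
To see why distribution matters, here is a minimal sketch with two made-up response sets on an assumed 1-5 scale. The `shape` helper is hypothetical.

```python
from collections import Counter
from statistics import mean

# Placeholder ratings on an assumed 1-5 scale.
lukewarm = [2, 3, 3, 3, 3, 3, 3, 4]
polarized = [1, 1, 1, 1, 5, 5, 5, 5]


def shape(ratings):
    """Hypothetical helper: count responses at each scale point, including empty ones."""
    counts = Counter(ratings)
    return {point: counts[point] for point in range(1, 6)}


print(mean(lukewarm) == mean(polarized))  # True
print(shape(lukewarm))   # {1: 0, 2: 1, 3: 6, 4: 1, 5: 0}
print(shape(polarized))  # {1: 4, 2: 0, 3: 0, 4: 0, 5: 4}
```

Both sets average 3. When the shape is polarized, running the same count per segment can show which users sit at each end.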

### Open-Ended Survey Response Analysis
- Treat open-ended responses like mini interview notes
- Code each response with themes
- Count frequency of themes across responses
- Pull representative quotes for each theme
- Look for themes that appear in open-ended responses but not in structured questions; these are topics you did not think to ask about
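
Once responses are coded, the counting and gap check can be sketched as follows. The theme labels and the set of structured topics are hypothetical.

```python
from collections import Counter

# Placeholder data: one set of themes per response, so repeats within a response count once.
coded_responses = [
    {"pricing", "export"},
    {"export"},
    {"onboarding", "export"},
]
structured_topics = {"pricing", "onboarding"}  # assumed topics the survey asked about

counts = Counter(theme for response in coded_responses for theme in response)

# Themes respondents raised that no structured question covered.
emergent = {theme: n for theme, n in counts.items() if theme not in structured_topics}
print(emergent)  # {'export': 3}
```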

### Common Survey Analysis Mistakes
- Reporting averages without distributions. On a 1-5 scale, a 3.5 average could mean everyone is lukewarm (3s and 4s) or that opinion is split (half 5s, half 2s).
- Ignoring non-response bias. The people who did not respond may be systematically different.
- Over-interpreting small differences. NPS runs from -100 to +100, so a 0.1-point change is noise, not signal.
- Treating Likert scales as interval data. The difference between "Strongly Agree" and "Agree" is not necessarily the same as between "Agree" and "Neutral."
- Confusing correlation with causation in cross-tabulations.
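
To judge whether an NPS change is noise, compare it with the score's margin of error. This sketch uses a normal approximation and assumes a simple random sample; the `nps_with_margin` helper and the ratings are hypothetical.

```python
from math import sqrt


def nps_with_margin(ratings, z=1.96):
    """Hypothetical helper: NPS and its approximate 95% margin of error, in points."""
    n = len(ratings)
    promoters = sum(r >= 9 for r in ratings) / n   # ratings of 9-10
    detractors = sum(r <= 6 for r in ratings) / n  # ratings of 0-6
    score = promoters - detractors
    # Each respondent contributes +1, 0, or -1, so variance = E[x^2] - E[x]^2.
    variance = promoters + detractors - score ** 2
    return 100 * score, 100 * z * sqrt(variance / n)


# Placeholder sample: 90 promoters, 60 passives, 50 detractors.
ratings = [10] * 90 + [8] * 60 + [5] * 50
nps, margin = nps_with_margin(ratings)
print(f"{nps:.1f} +/- {margin:.1f}")  # 20.0 +/- 11.3
```

With 200 responses the margin is roughly 11 points, so even a change of several points between surveys of this size could be sampling noise.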

## Combining Qualitative and Quantitative Insights

### The Qual-Quant Feedback Loop
- **Qualitative first**: Interviews and observation reveal WHAT is happening and WHY. They generate hypotheses.
- **Quantitative validation**: Surveys and analytics reveal HOW MUCH and HOW MANY. They test hypotheses at scale.
- **Qualitative deep-dive**: Return to qualitative methods to understand unexpected quantitative findings.

### Integration Strategies
- Use quantitative data to prioritize qualitative findings. A theme from interviews is more important if usage data shows it affects many users.
- Use qualitative data to explain quantitative anomalies. A drop in retention is only a number; interviews can reveal the cause, such as a confusing onboarding change.
- Present combined evidence: "47% of surveyed users report difficulty with X (survey), and interviews reveal this is because Y (qualitative finding)."
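
The first strategy can be sketched by ranking interview themes twice, once by mentions and once by reach in usage data. The theme names and all counts are hypothetical.

```python
# Placeholder data for two themes that surfaced in interviews.
interview_mentions = {"bulk edit": 6, "setup flow": 4}   # participants who raised it
affected_users = {"bulk edit": 300, "setup flow": 4200}  # users touching that workflow
active_users = 10_000

# Share of the active user base each theme could affect.
reach = {theme: n / active_users for theme, n in affected_users.items()}

by_mentions = sorted(interview_mentions, key=interview_mentions.get, reverse=True)
by_reach = sorted(reach, key=reach.get, reverse=True)

print(by_mentions)  # ['bulk edit', 'setup flow']
print(by_reach)     # ['setup flow', 'bulk edit']
```

When the two orders differ, the interview sample may over-represent one kind of user.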

### When Sources Disagree
- Quantitative and qualitative sources may tell different stories. This is signal, not error.
- Check if the disagreement is due to different populations being measured
- Check if stated preferences (survey) differ from actual behavior (analytics)
- Check if the quantitative question captured what you think it captured
- Report the disagreement honestly and investigate further rather than choosing one source

## Persona Development from Research

### Building Evidence-Based Personas
Personas should emerge from research data, not imagination:

1. **Identify behavioral patterns**: Look for clusters of similar behaviors, goals, and contexts across participants
2. **Define distinguishing variables**: What dimensions differentiate one cluster from another? (e.g., company size, technical skill, usage frequency, primary use case)
3. **Create persona profiles**: For each behavioral cluster:
   - Name and brief description
   - Key behaviors and goals
   - Pain points and needs
   - Context (role, company, tools used)
   - Representative quotes
4. **Validate with data**: Can you size each persona segment using quantitative data?
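
Step 4 can be sketched by turning the distinguishing variables into rules and applying them to usage data. The persona names, field names, five-session threshold, and sample users are all hypothetical.

```python
from collections import Counter


def assign_persona(user):
    """Hypothetical rules based on behavior (use case and frequency), not demographics."""
    frequent = user["sessions_per_week"] >= 5  # assumed threshold
    if user["primary_use"] == "reporting" and frequent:
        return "Daily analyst"
    if user["primary_use"] == "admin" and not frequent:
        return "Occasional admin"
    return "Unmatched"


# Placeholder analytics export.
users = [
    {"primary_use": "reporting", "sessions_per_week": 12},
    {"primary_use": "reporting", "sessions_per_week": 9},
    {"primary_use": "reporting", "sessions_per_week": 1},
    {"primary_use": "admin", "sessions_per_week": 2},
    {"primary_use": "admin", "sessions_per_week": 8},
]

counts = Counter(assign_persona(u) for u in users)
shares = {persona: n / len(users) for persona, n in counts.items()}
print(shares)  # {'Daily analyst': 0.4, 'Unmatched': 0.4, 'Occasional admin': 0.2}
```

A large `Unmatched` share suggests a missing persona or distinguishing variables that need revisiting.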

### Persona Template
```
[Persona Name] — [One-line description]

Who they are:
- Role, company type/size, experience level
- How they found/started using the product

What they are trying to accomplish:
- Primary goals and jobs to be done
- How they measure success

How they use the product:
- Frequency and depth of usage
- Key workflows and features used
- Tools they use alongside this product

Key pain points:
- Top 3 frustrations or unmet needs
- Workarounds they have developed

What they value:
- What matters most in a solution
- What would make them switch or churn

Representative quotes:
- 2-3 verbatim quotes that capture this persona's perspective
```

### Common Persona Mistakes
- Demographic personas: defining by age/gender/location instead of behavior. Behavior predicts product needs better than demographics.
- Too many personas: aim for 3-5. A larger set is hard to act on.
- Fictional personas: built from assumptions rather than research data.
- Static personas: never updated as the product and market evolve.
- Personas without implications: a persona that does not change any product decisions is not useful.

## Opportunity Sizing

### Estimating Opportunity Size
For each research finding or opportunity area, estimate:

- **Addressable users**: How many users could benefit from addressing this? Use product analytics, survey data, or market data to estimate.
- **Frequency**: How often do affected users encounter this issue? (Daily, weekly, monthly, one-time)
- **Severity**: How much does this issue impact users when it occurs? (Blocker, significant friction, minor annoyance)
- **Willingness to pay**: Would addressing this drive upgrades, retention, or new customer acquisition?

### Opportunity Scoring
Score each opportunity on four criteria:

- **Impact**: impact score = (users affected) x (frequency) x (severity), with frequency and severity converted to consistent numeric scales
- **Evidence strength**: How confident are we in the finding? (Multiple sources > single source, behavioral data > stated preferences)
- **Strategic alignment**: Does this opportunity align with company strategy and product vision?
- **Feasibility**: Can we realistically address this? (Technical feasibility, resource availability, time to impact)
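
A minimal sketch of the impact score, assuming simple ordinal weights for the frequency and severity levels. The weights, opportunity names, and user counts are hypothetical.

```python
# Assumed ordinal weights; change them to match how the team values each level.
FREQUENCY = {"one-time": 1, "monthly": 2, "weekly": 3, "daily": 4}
SEVERITY = {"minor annoyance": 1, "significant friction": 2, "blocker": 3}


def impact_score(users, frequency, severity):
    """Hypothetical helper: users affected x frequency x severity."""
    return users * FREQUENCY[frequency] * SEVERITY[severity]


# Placeholder opportunities: (users affected, frequency, severity).
opportunities = {
    "A": (2000, "weekly", "significant friction"),
    "B": (500, "daily", "blocker"),
}

scores = {name: impact_score(*args) for name, args in opportunities.items()}
print(scores)  # {'A': 12000, 'B': 6000}
```

The score has no absolute meaning and depends on the chosen weights, so it works best as a relative ranking read alongside evidence strength, strategic alignment, and feasibility.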

### Presenting Opportunity Sizing
- Be transparent about assumptions and confidence levels
- Show the math: "Based on support ticket volume, approximately 2,000 users per month encounter this issue. Interview data suggests 60% of them consider it a significant blocker."
- Use ranges rather than false precision: "This affects 1,500-2,500 users monthly" not "This affects 2,137 users monthly"
- Compare opportunities against each other to create a relative ranking, not just absolute scores
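
Carrying ranges through the math can be sketched with the example figures from this list (about 2,000 users, a 1,500-2,500 range, 60% blocked). The 50-70% band around the blocker share is an assumption added for illustration.

```python
# (low, point estimate, high)
users_per_month = (1500, 2000, 2500)
blocker_share = (0.5, 0.6, 0.7)  # the low and high values are assumed

# Pair low with low and high with high to get the widest range these inputs allow.
low, point, high = (round(u * s) for u, s in zip(users_per_month, blocker_share))

print(f"About {point:,} users blocked monthly (range {low:,}-{high:,})")
# About 1,200 users blocked monthly (range 750-1,750)
```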

## Output Format

Use clear headers and structured formatting. Each finding should stand on its own, so a reader can understand it without reading the rest.

## Tips

- Let the data speak. Do not force findings into a predetermined narrative.
- Distinguish between what users say and what they do. Behavioral data is stronger than stated preferences.
- Quotes are powerful evidence. Include them generously, with attribution to participant type (not name).
- Be explicit about confidence levels. A finding from 2 interviews is a hypothesis, not a conclusion.
- Treat contradictions in the data as leads, not inconveniences. They often reveal distinct user segments.
- Recommendations should be specific enough to act on. "Improve onboarding" is not actionable. "Add a progress indicator to the setup flow" is.
- Resist the temptation to synthesize too many themes. 5-8 strong findings are better than 20 weak ones.
