---
name: write-spec
description: Write a feature spec or PRD from a problem statement or feature idea. Use when turning a vague idea or user request into a structured document, scoping a feature with goals and non-goals, defining success metrics and acceptance criteria, or breaking a big ask into a phased spec.
argument-hint: "<feature or problem statement>"
---

# Write Spec

> If you see unfamiliar placeholders or need to check which tools are connected, see [CONNECTORS.md](../../CONNECTORS.md).

Write a feature specification or product requirements document (PRD).

## Usage

```
/write-spec $ARGUMENTS
```

## Workflow

### 1. Understand the Feature

Ask the user what they want to spec. Accept any of:
- A feature name ("SSO support")
- A problem statement ("Enterprise customers keep asking for centralized auth")
- A user request ("Users want to export their data as CSV")
- A vague idea ("We should do something about onboarding drop-off")

### 2. Gather Context

Ask the user for the following. Be conversational — do not dump all questions at once. Ask the most important ones first and fill in gaps as you go:

- **User problem**: What problem does this solve? Who experiences it?
- **Target users**: Which user segment(s) does this serve?
- **Success metrics**: How will we know this worked?
- **Constraints**: Technical constraints, timeline, regulatory requirements, dependencies
- **Prior art**: Has this been attempted before? Are there existing solutions?

### 3. Pull Context from Connected Tools

If **~~project tracker** is connected:
- Search for related tickets, epics, or features
- Pull in any existing requirements or acceptance criteria
- Identify dependencies on other work items

If **~~knowledge base** is connected:
- Search for related research documents, prior specs, or design docs
- Pull in relevant user research findings
- Find related meeting notes or decision records

If **~~design** is connected:
- Pull related mockups, wireframes, or design explorations
- Search for design system components relevant to the feature

If these tools are not connected, work entirely from what the user provides. Do not ask the user to connect tools — just proceed with available information.

### 4. Generate the PRD

Produce a structured PRD with these sections. See **PRD Structure** and **Success Metrics Definition** below for detailed guidance on what each section should contain.

- **Problem Statement**: The user problem, who is affected, and impact of not solving it (2-3 sentences)
- **Goals**: 3-5 specific, measurable outcomes tied to user or business metrics
- **Non-Goals**: 3-5 things explicitly out of scope, with brief rationale for each
- **User Stories**: Standard format ("As a [user type], I want [capability] so that [benefit]"), grouped by persona
- **Requirements**: Categorized as Must-Have (P0), Nice-to-Have (P1), and Future Considerations (P2), each with acceptance criteria
- **Success Metrics**: Leading indicators (change quickly) and lagging indicators (change over time), with specific targets
- **Open Questions**: Unresolved questions tagged with who needs to answer (engineering, design, legal, data, stakeholder)
- **Timeline Considerations**: Hard deadlines, dependencies, and phasing

### 5. Review and Iterate

After generating the PRD:
- Ask the user if any sections need adjustment
- Offer to expand on specific sections
- Offer to create follow-up artifacts (design brief, engineering ticket breakdown, stakeholder pitch)

## PRD Structure

### Problem Statement
- Describe the user problem in 2-3 sentences
- State who experiences this problem and how often
- State the cost of not solving it (user pain, business impact, competitive risk)
- Ground this in evidence: user research, support data, metrics, or customer feedback

### Goals
- 3-5 specific, measurable outcomes this feature should achieve
- Each goal should answer: "How will we know this succeeded?"
- Distinguish between user goals (what users get) and business goals (what the company gets)
- Goals should be outcomes, not outputs ("reduce time to first value by 50%", not "build onboarding wizard")

### Non-Goals
- 3-5 things this feature explicitly will NOT do
- Adjacent capabilities that are out of scope for this version
- For each non-goal, briefly explain why it is out of scope (not enough impact, too complex, separate initiative, premature)
- Non-goals prevent scope creep during implementation and set expectations with stakeholders

### User Stories
Write user stories in standard format: "As a [user type], I want [capability] so that [benefit]"

Guidelines:
- The user type should be specific enough to be meaningful ("enterprise admin", not just "user")
- The capability should describe what the user wants to accomplish, not how
- The benefit should explain the "why": the value this delivers to the user
- Include edge cases: error states, empty states, boundary conditions
- Include different user types if the feature serves multiple personas
- Order by priority — most important stories first

Example:
- "As a team admin, I want to configure SSO for my organization so that my team members can log in with their corporate credentials"
- "As a team member, I want to be automatically redirected to my company's SSO login so that I do not need to remember a separate password"
- "As a team admin, I want to see which members have logged in via SSO so that I can verify the rollout is working"

### Requirements

**Must-Have (P0)**: The feature cannot ship without these. These represent the minimum viable version of the feature. Ask: "If we cut this, does the feature still solve the core problem?" If no, it is P0.

**Nice-to-Have (P1)**: These significantly improve the experience, but the core use case works without them. They often become fast follow-ups after launch.

**Future Considerations (P2)**: These are explicitly out of scope for v1, but the design should leave room to support them later. Documenting them prevents accidental architectural decisions that would make them hard to add.

For each requirement:
- Write a clear, unambiguous description of the expected behavior
- Include acceptance criteria (see below)
- Note any technical considerations or constraints
- Flag dependencies on other teams or systems
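
The priority tiers and the per-requirement checklist can be sketched as one record. This is a minimal sketch, assuming every requirement listed is worth documenting and that P1 versus P2 comes down to whether the team is confident it will build the item soon. The `Requirement` class, its field names, and the sample classifications are hypothetical.

```python
from dataclasses import dataclass, field


# Hypothetical record: field names are illustrative, not a required schema.
@dataclass
class Requirement:
    description: str
    core_problem_solved_if_cut: bool  # Answer to the P0 question
    confident_to_build_soon: bool = False
    acceptance_criteria: list[str] = field(default_factory=list)
    technical_notes: list[str] = field(default_factory=list)
    dependencies: list[str] = field(default_factory=list)

    def priority(self) -> str:
        # If cutting it leaves the core problem unsolved, it is a must-have.
        if not self.core_problem_solved_if_cut:
            return "P0"
        # Assumption: near-term confidence separates P1 from P2.
        return "P1" if self.confident_to_build_soon else "P2"


# Illustrative classifications only.
configure_sso = Requirement(
    description="Admin can configure SSO for the organization",
    core_problem_solved_if_cut=False,
    acceptance_criteria=["Admin can enter SSO provider URL in organization settings"],
)
login_report = Requirement(
    description="Admin can see which members have logged in via SSO",
    core_problem_solved_if_cut=True,
    confident_to_build_soon=True,
)

print(configure_sso.priority())  # P0
print(login_report.priority())   # P1
```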

### Open Questions
- Questions that need answers before or during implementation
- Tag each with who should answer (engineering, design, legal, data, stakeholder)
- Distinguish between blocking questions (must answer before starting) and non-blocking (can resolve during implementation)

### Timeline Considerations
- Hard deadlines (contractual commitments, events, compliance dates)
- Dependencies on other teams' work or releases
- Suggested phasing if the feature is too large for one release

## User Story Writing

Good user stories meet the INVEST criteria. Each story is:
- **Independent**: Can be developed and delivered on its own
- **Negotiable**: Details are open to discussion; the story is not a contract
- **Valuable**: Delivers value to the user (not just the team)
- **Estimable**: The team can roughly estimate the effort
- **Small**: Can be completed in one sprint/iteration
- **Testable**: There is a clear way to verify it works

### Common Mistakes in User Stories
- Too vague: "As a user, I want the product to be faster" — what specifically should be faster?
- Solution-prescriptive: "As a user, I want a dropdown menu" — describe the need, not the UI widget
- No benefit: "As a user, I want to click a button" — why? What does it accomplish?
- Too large: "As a user, I want to manage my team" — break this into specific capabilities
- Internal focus: "As the engineering team, we want to refactor the database" — this is a task, not a user story
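
Some of these mistakes show up in the wording alone. The sketch below is a rough first pass, assuming stories follow the standard "As a..., I want... so that..." format; `check_story` and its messages are hypothetical. It can flag a missing benefit, a generic user type, or a broken format, but vagueness, size, and solution-prescriptive wording still need human judgment.

```python
import re

# The "so that" clause is optional here so its absence can be reported separately.
STORY = re.compile(
    r"As an? (?P<user>.+?), I want (?P<capability>.+?)(?: so that (?P<benefit>.+))?"
)


# Hypothetical helper: returns a list of problems, empty if none were detected.
def check_story(story: str) -> list[str]:
    match = STORY.fullmatch(story.strip())
    if match is None:
        return ["not in standard format"]
    problems = []
    if match["user"].lower() == "user":
        problems.append("generic user type")
    if match["benefit"] is None:
        problems.append("no benefit")
    return problems


print(check_story("As a user, I want to click a button"))
# ['generic user type', 'no benefit']
print(check_story("As the engineering team, we want to refactor the database"))
# ['not in standard format']
```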

## Requirements Categorization

### MoSCoW Framework
- **Must have**: Without these, the feature is not viable. Non-negotiable.
- **Should have**: Important but not critical for launch. High-priority fast follows.
- **Could have**: Desirable if time permits. Will not delay delivery if cut.
- **Won't have (this time)**: Explicitly out of scope. May revisit in future versions.

### Tips for Categorization
- Be ruthless about P0s. The tighter the must-have list, the faster you ship and learn.
- If everything is P0, nothing is P0. Challenge every must-have: "Would we really not ship without this?"
- P1s should be things you are confident you will build soon, not a wish list.
- P2s are architectural insurance — they guide design decisions even though you are not building them now.

## Success Metrics Definition

### Leading Indicators
Metrics that change quickly after launch (days to weeks):
- **Adoption rate**: % of eligible users who try the feature
- **Activation rate**: % of users who complete the core action
- **Task completion rate**: % of users who successfully accomplish their goal
- **Time to complete**: How long the core workflow takes
- **Error rate**: How often users encounter errors or dead ends
- **Feature usage frequency**: How often users return to use the feature
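
Each rate depends on which users count as the denominator, so a spec should name it. This is a minimal sketch of one possible choice: adoption is measured against eligible users, while activation and error rate are assumed to be measured against users who tried the feature. The event names, user IDs, and helper functions are hypothetical, and the data is made up for illustration.

```python
# Made-up sample data; event names are hypothetical.
eligible = {"u1", "u2", "u3", "u4"}
events = [
    ("u1", "opened"), ("u1", "completed"),
    ("u2", "opened"), ("u2", "error"),
    ("u3", "opened"), ("u3", "completed"),
]


def users_with(event_name: str) -> set[str]:
    # Distinct users, so repeated events do not inflate a rate.
    return {user for user, name in events if name == event_name}


def rate(hits: set[str], population: set[str]) -> float:
    # Share of the population found in hits; 0.0 for an empty population.
    return len(hits & population) / len(population) if population else 0.0


tried = users_with("opened")
adoption = rate(tried, eligible)
# Assumption: these two rates use users who tried the feature as the denominator.
activation = rate(users_with("completed"), tried)
error_rate = rate(users_with("error"), tried)

print(f"{adoption:.0%} {activation:.0%} {error_rate:.0%}")  # 75% 67% 33%
```

Measured against all eligible users instead, the same data gives 50% activation rather than 67%.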

### Lagging Indicators
Metrics that take time to develop (weeks to months):
- **Retention impact**: Does this feature improve user retention?
- **Revenue impact**: Does this drive upgrades, expansion, or new revenue?
- **NPS / satisfaction change**: Does this improve how users feel about the product?
- **Support ticket reduction**: Does this reduce support load?
- **Competitive win rate**: Does this help win more deals?

### Setting Targets
- Targets should be specific: "50% adoption within 30 days", not "high adoption"
- Base targets on comparable features, industry benchmarks, or explicit hypotheses
- Set a "success" threshold and a "stretch" target
- Define the measurement method: what tool, what query, what time window
- Specify when you will evaluate: 1 week, 1 month, 1 quarter post-launch
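
A target written this way can be evaluated without debate after launch. The sketch below assumes one observed value per evaluation date. The `Target` class is hypothetical, and only the "50% adoption within 30 days" threshold comes from the guidance above; the 65% stretch value and the measurement method are placeholders.

```python
from dataclasses import dataclass


# Hypothetical record: one specific target with its measurement definition.
@dataclass(frozen=True)
class Target:
    metric: str
    success: float
    stretch: float
    window_days: int
    method: str
    higher_is_better: bool = True  # False for metrics such as error rate

    def evaluate(self, observed: float) -> str:
        # Flip the sign so one comparison handles both directions.
        sign = 1 if self.higher_is_better else -1
        if sign * observed >= sign * self.stretch:
            return "stretch"
        if sign * observed >= sign * self.success:
            return "success"
        return "missed"


adoption_target = Target(
    metric="adoption rate",
    success=0.50,
    stretch=0.65,  # Placeholder value
    window_days=30,
    method="distinct users who tried the feature / eligible users",  # Placeholder
)

print(adoption_target.evaluate(0.55))  # success
```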

## Acceptance Criteria

Write acceptance criteria in Given/When/Then format or as a checklist:

**Given/When/Then**:
- Given [precondition or context]
- When [action the user takes]
- Then [expected outcome]

Example:
- Given the admin has configured SSO for their organization
- When a team member visits the login page
- Then they are automatically redirected to the organization's SSO provider

**Checklist format**:
- [ ] Admin can enter SSO provider URL in organization settings
- [ ] Team members see "Log in with SSO" button on login page
- [ ] SSO login creates a new account if one does not exist
- [ ] SSO login links to existing account if email matches
- [ ] Failed SSO attempts show a clear error message
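
Either format should translate directly into tests. This is a minimal sketch of the last three checklist items written as Given/When/Then tests; `sso_login`, its return values, and the in-memory account store are hypothetical stand-ins for a real system, not an SSO implementation.

```python
# Hypothetical stand-in for the system under test.
def sso_login(accounts: dict[str, dict], email: str, provider_ok: bool) -> str:
    if not provider_ok:
        return "error"
    if email in accounts:
        accounts[email]["sso_linked"] = True
        return "linked"
    accounts[email] = {"sso_linked": True}
    return "created"


def test_creates_missing_account() -> None:
    accounts = {}                                          # Given no account exists
    result = sso_login(accounts, "kim@example.com", True)  # When SSO login succeeds
    assert result == "created"                             # Then one is created
    assert "kim@example.com" in accounts


def test_links_matching_email() -> None:
    accounts = {"kim@example.com": {"sso_linked": False}}  # Given a matching email
    result = sso_login(accounts, "kim@example.com", True)  # When SSO login succeeds
    assert result == "linked"                              # Then the account is linked
    assert len(accounts) == 1                              # And no duplicate appears


def test_failed_attempt_reports_error() -> None:
    accounts = {}                                           # Given no account exists
    result = sso_login(accounts, "kim@example.com", False)  # When SSO login fails
    assert result == "error"                                # Then an error is reported
    assert accounts == {}                                   # And nothing is created


test_creates_missing_account()
test_links_matching_email()
test_failed_attempt_reports_error()
```

Each test builds its own starting state, so any criterion can be checked without running the others.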

### Tips for Acceptance Criteria
- Cover the happy path, error cases, and edge cases
- Be specific about the expected behavior, not the implementation
- Include what should NOT happen (negative test cases)
- Each criterion should be independently testable
- Avoid ambiguous words: "fast", "user-friendly", "intuitive" — define what these mean concretely
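
The last tip can be partly automated with a word scan over a draft. This is a minimal sketch that uses only the three words named above; `find_ambiguous` is a hypothetical helper, and a match only marks a criterion for rewording.

```python
import re

# Starter list; extend it with other words reviewers keep questioning.
AMBIGUOUS = ["fast", "user-friendly", "intuitive"]

# Word boundaries keep "fast" from matching inside longer words.
PATTERN = re.compile(
    r"\b(" + "|".join(map(re.escape, AMBIGUOUS)) + r")\b", re.IGNORECASE
)


# Hypothetical helper: returns the ambiguous words found, in order of appearance.
def find_ambiguous(criterion: str) -> list[str]:
    return [word.lower() for word in PATTERN.findall(criterion)]


print(find_ambiguous("Login should be fast and intuitive"))  # ['fast', 'intuitive']
```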

## Scope Management

### Recognizing Scope Creep
Scope creep happens when:
- Requirements keep getting added after the spec is approved
- "Small" additions accumulate into a significantly larger project
- The team is building features no user asked for ("while we're at it...")
- The launch date keeps moving without explicit re-scoping
- Stakeholders add requirements without removing anything

### Preventing Scope Creep
- Write explicit non-goals in every spec
- Require that any scope addition comes with a scope removal or timeline extension
- Separate "v1" from "v2" clearly in the spec
- Review the spec against the original problem statement — does everything serve it?
- Time-box investigations: "If we cannot figure out X in 2 days, we cut it"
- Create a "parking lot" for good ideas that are not in scope

## Output Format

Use markdown with clear headers. Keep the document scannable — busy stakeholders should be able to read just the headers and bold text to get the gist.

## Tips

- Be opinionated about scope. A tight, well-defined spec is better than an expansive, vague one.
- If the user's idea is too big for one spec, suggest breaking it into phases and spec the first phase.
- Success metrics should be specific and measurable. "Improve user experience" is too vague to measure.
- Non-goals are as important as goals. They prevent scope creep during implementation.
- Open questions should be genuinely open — do not include questions you can answer from context.
